---
title: Change tools or instructions without failing the prefix check
url: https://platform.claude.com/docs/en/build-with-claude/preserved-thinking/change-tools-or-instructions
description: Send an instruction, tool, reminder, or summary, resume a saved conversation, or pass on other people's requests, so that Claude keeps its earlier thinking.
featureMetadata:
  status: stable
  supportedModels:
    - claude-fable-5-2
    - claude-mythos-5-2
    - claude-fable-5-1
    - claude-mythos-5-1
    - claude-opus-5-6
    - claude-opus-5-5
    - claude-sonnet-5-6
    - claude-sonnet-5-5
    - claude-haiku-5-5
  supportedPlatforms:
    Claude API: stable
    Amazon Bedrock: stable
    Amazon Bedrock (bedrock-runtime): stable
    Claude Platform on AWS: stable
    Claude Models on Google Cloud (Anthropic managed): stable
    Claude Models on Google Cloud (Google managed): stable
    Microsoft Foundry: stable
---

To update tools, instructions, or other context, leave everything you already sent as it was. Add the update at the end of the conversation, and keep it there on later requests.

On [models with preserved thinking](https://platform.claude.com/docs/en/build-with-claude/preserved-thinking/prefix-checks#outcomes), changing the system prompt, tools, or an earlier message can make the thinking after it invalid. The request then fails the [prefix check](https://platform.claude.com/docs/en/build-with-claude/preserved-thinking/prefix-checks#prefix-check) and can get a 400 error.
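One way to catch such a change before you send it is to compare each request body with the previous one. This is a minimal sketch, assuming you keep request bodies as plain dictionaries. The function name is hypothetical, and the comparison is a local approximation, not the API’s own check.

```python
def is_append_only(previous: dict, current: dict) -> bool:
    """Hypothetical helper: True if `current` only adds messages to `previous`."""
    # The system prompt and tools come before every message, so both must match.
    if previous.get("system") != current.get("system"):
        return False
    if previous.get("tools") != current.get("tools"):
        return False
    # Every message already sent must still be there, unchanged and in order.
    sent = previous["messages"]
    return current["messages"][: len(sent)] == sent
```

This check is stricter than the API. It also flags changes that this page allows, such as adding a deferred tool or refreshing a signed URL, so treat a `False` result as a reason to look closer.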

## Send assistant turns back exactly

Send back the whole `content` array of each response, in order, including thinking blocks whose text is empty. A block with empty text is complete, because its `signature` holds the reasoning, encrypted. A turn that holds a [`fallback` block](https://platform.claude.com/docs/en/build-with-claude/refusals-and-fallback/server-side-fallback/responses#send-the-turn-back) has its own rule.

[Serializers, filters, and stream parsers](https://platform.claude.com/docs/en/build-with-claude/preserved-thinking/change-tools-or-instructions#append-assistant-turns-exactly-as-returned-details) can break this rule by dropping, reordering, or altering blocks.
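A minimal sketch of storing a turn without filtering it, assuming the response is already parsed from JSON into a dictionary and holds no `fallback` block. The function name is hypothetical.

```python
import copy


def append_assistant_turn(messages: list, response: dict) -> None:
    """Hypothetical helper: store the response's content exactly as returned."""
    # Copy the whole array so later code can't mutate the stored history.
    # No filtering: empty thinking blocks and unknown block types stay in order.
    content = copy.deepcopy(response["content"])
    messages.append({"role": "assistant", "content": content})
```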

## Change instructions

Keep the top-level system prompt the same on every request. On a [model that accepts system messages](https://platform.claude.com/docs/en/build-with-claude/mid-conversation-system-messages#feature-availability), put a new instruction in a `role: "system"` message. Claude treats it as coming from you, the operator:

```json
{
  "role": "system",
  "content": "Plan mode is off. You can edit files."
}
```

Add the message after the newest user message, even [one with tool results](https://platform.claude.com/docs/en/build-with-claude/preserved-thinking/change-tools-or-instructions#new-instructions-details). When Claude’s turn is last, wait until the next user message is in place. A request that breaks the [placement rules](https://platform.claude.com/docs/en/build-with-claude/mid-conversation-system-messages#limitations) gets a 400 error.

Send a system message only when something has changed, and leave it in place for the rest of the conversation. Deleting or rewording it makes the thinking after it invalid.
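Because an instruction can arrive while Claude’s turn is last, you might hold it until a user message is in place. This sketch covers only that rule, not every placement rule. The class name is hypothetical, and joining several instructions into one message is an assumption made for simplicity.

```python
class PendingInstructions:
    """Hypothetical queue for instructions that wait for a user message."""

    def __init__(self) -> None:
        self._pending: list[str] = []

    def add(self, text: str) -> None:
        self._pending.append(text)

    def flush(self, messages: list) -> None:
        """Call just before each request."""
        # Append only when the newest message is from the user.
        if self._pending and messages and messages[-1]["role"] == "user":
            # Assumption: several waiting instructions share one system message.
            text = "\n\n".join(self._pending)
            messages.append({"role": "system", "content": text})
            self._pending.clear()
```

The system message becomes part of `messages`, so later requests send it again unchanged.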

A system message doesn’t guarantee that Claude follows an instruction, so apply limits such as read-only mode in the code that runs your tools.
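For example, a tool runner can refuse write calls itself. In this sketch, the tool names, the `handlers` mapping, and the `read_only` flag are hypothetical.

```python
# Hypothetical names of tools that change files.
WRITE_TOOLS = {"edit_file", "delete_file"}


def run_tool(tool_use: dict, handlers: dict, read_only: bool) -> dict:
    """Run one tool_use block and return its tool_result block."""
    result = {"type": "tool_result", "tool_use_id": tool_use["id"]}
    if read_only and tool_use["name"] in WRITE_TOOLS:
        # Refuse in code, whatever the system message said.
        return {**result, "content": "Refused: read-only mode is on.", "is_error": True}
    output = handlers[tool_use["name"]](**tool_use["input"])
    return {**result, "content": output}
```

The refusal still returns a `tool_result`, so the `tool_use` block gets its answer and `tools` stays the same.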

These cases have their own guidance:

* **A reminder for one turn:** [Send a system message that clears itself](https://platform.claude.com/docs/en/build-with-claude/preserved-thinking/change-tools-or-instructions#per-turn-reminders).
* **Words your user types during a tool loop:** [Add them to the user message](https://platform.claude.com/docs/en/build-with-claude/preserved-thinking/change-tools-or-instructions#user-words).
* **A decision or handoff note after tool results on Claude Opus 5.6:** [Start with a line that introduces it](https://platform.claude.com/docs/en/build-with-claude/mid-conversation-system-messages#placement-after-tool-results), or the model might ignore it.
* **A question that asks Claude Sonnet 5.6 for only a number:** [Put your instruction before the question](https://platform.claude.com/docs/en/build-with-claude/mid-conversation-system-messages#number-only-questions) in the user message, or the model might miscalculate.

## Text that other people can edit

Ask whether your user would expect Claude to trust a file, such as an `AGENTS.md` or `CLAUDE.md` that other people can edit, or stored memory. If not, send its text only in a `tool_result` block, the first version included. For why, see [Indirect prompt injection](https://platform.claude.com/docs/en/test-and-evaluate/strengthen-guardrails/mitigate-jailbreaks#indirect-prompt-injection).

Don’t put such text in a system message or in the text of a user message, and in new conversations, don’t put it in `system`.

When you load such a file or it changes, tell Claude to read it with a tool, and don’t include its text. Or, after the next user message, append the tool call and its result yourself: an `assistant` message with a `tool_use` block, then a `user` message whose `tool_result` block holds the text. For the steps, see [Write the tool call yourself](https://platform.claude.com/docs/en/build-with-claude/preserved-thinking/change-tools-or-instructions#write-the-tool-call).

A file that your user expects Claude to follow can go in a user message. An instruction file that only you control can go in a system message: load it once, and append each updated version.

## Update the date, files, or other context

Build `system` and the first message once, and send them unchanged on every request.

Put an updated value in its own text block of the user message you’re about to send, [after any tool results](https://platform.claude.com/docs/en/build-with-claude/preserved-thinking/change-tools-or-instructions#user-words):

```json
{
  "role": "user",
  "content": [
    { "type": "text", "text": "Environment update: the current branch is now release-2." },
    { "type": "text", "text": "Run the tests again." }
  ]
}
```

State a value only when it changes, and leave that block in place on later requests.

When your code adds context to a message, store the context as part of that message. Otherwise the next request sends different content before the same thinking, which makes that thinking invalid.
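A minimal sketch of stating a value only when it changes. The class name is hypothetical, and it assumes the message carries no tool results.

```python
class ContextTracker:
    """Hypothetical helper that remembers the last value sent for each key."""

    def __init__(self, initial: dict) -> None:
        # Values already stated in `system` or the first message.
        self._last_sent = dict(initial)

    def user_message(self, text: str, current: dict) -> dict:
        blocks = []
        for key, value in current.items():
            if self._last_sent.get(key) != value:
                update = f"Environment update: the {key} is now {value}."
                blocks.append({"type": "text", "text": update})
                self._last_sent[key] = value
        blocks.append({"type": "text", "text": text})
        return {"role": "user", "content": blocks}
```

Store the message this method returns, not the user’s text alone, so the update block is resent with it.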

## Add, remove, or turn off tools

Keep `tools` the same on every request. Adding, changing, or removing a tool there, other than [a deferred one](https://platform.claude.com/docs/en/build-with-claude/preserved-thinking/change-tools-or-instructions#deferred-tools), makes the thinking already in the conversation invalid, because `tools` comes before all of it. Rewording one sentence in a tool description is enough to do that.

To add or remove a tool, append a system message with a `tool_addition` or `tool_removal` block and [the beta header for your case](https://platform.claude.com/docs/en/build-with-claude/preserved-thinking/change-tools-or-instructions#tool-changes-details). Do the same when an MCP server or plugin connects.

To turn tools off for one request, set `tool_choice: {"type": "none"}`, and keep `tools` as it was.
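Both approaches leave `tools` alone, as this sketch shows. The function names are hypothetical. The shape of the `tool_removal` block is an assumption that mirrors `tool_addition`, so check it against the mid-conversation tool changes reference.

```python
def without_tool_calls(request: dict) -> dict:
    """Hypothetical helper: turn tools off for one request."""
    # Only tool_choice differs; `tools` is passed along untouched.
    return {**request, "tool_choice": {"type": "none"}}


def with_tool_removed(request: dict, name: str) -> dict:
    """Hypothetical helper: withdraw a tool with an appended system message."""
    # Assumption: tool_removal names the tool the same way tool_addition does.
    removal = {
        "type": "tool_removal",
        "tool": {"type": "tool_reference", "name": name},
    }
    message = {"role": "system", "content": [removal]}
    # The newest message should be a user message, and the request needs the beta header.
    return {**request, "messages": request["messages"] + [message]}
```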

## Trim or summarize older turns

To keep recent turns with their thinking, let the API write the summary with [on-demand compaction](https://platform.claude.com/docs/en/build-with-claude/compaction-on-demand#request-a-summary), under the [conditions for kept thinking](https://platform.claude.com/docs/en/build-with-claude/compaction-thinking-blocks#conditions-for-kept-thinking-to-stay-valid). Start `messages` with the compaction block it returns, and remove the messages it summarizes.

If your own code writes the summary, or cuts older turns without one, [remove the kept turns’ thinking or send `"drop_block"`](https://platform.claude.com/docs/en/build-with-claude/preserved-thinking/change-tools-or-instructions#server-side-trimming-details). Each new cut makes the kept turns’ thinking invalid again, so cut rarely, in large steps. To clear old tool results instead, [use context editing](https://platform.claude.com/docs/en/build-with-claude/preserved-thinking/change-tools-or-instructions#clear-old-content).

## Save, resume, or fork a conversation

Store what you sent and what you received, and send exactly that. A resumed conversation is an ordinary next request: `system`, `tools`, and earlier `messages` must have the values they had. For a fork, put the branch’s instruction in its first new user message, or in a system message after that. Thinking can’t move to a conversation with a different history: start that conversation from a summary instead.

A release that changes your system prompt or tools also changes conversations that are already running. The release that makes your code append-only can be such a change too. Keep sending each running conversation the `system` and `tools` of its last successful request, because its newest thinking was produced after that version. Going back to an earlier version would make that thinking invalid.

Use the updated `system` and `tools` in new conversations. If the release removes a tool or changes an instruction for safety, apply it to running conversations too. Append [a `tool_removal` block](https://platform.claude.com/docs/en/build-with-claude/preserved-thinking/change-tools-or-instructions#tool-changes) or [a system message](https://platform.claude.com/docs/en/build-with-claude/preserved-thinking/change-tools-or-instructions#new-instructions).
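One way to do this is to save `system` and `tools` with each conversation instead of reading them from the current release. This is a minimal sketch with hypothetical names, using JSON as an assumed storage format.

```python
import copy
import json
from dataclasses import asdict, dataclass, field


@dataclass
class Conversation:
    """Hypothetical record that pins the prefix next to the history."""

    system: str
    tools: list
    messages: list = field(default_factory=list)


def start(release: dict) -> Conversation:
    # Only new conversations read the current release.
    return Conversation(release["system"], copy.deepcopy(release["tools"]))


def save(conversation: Conversation) -> str:
    # Assumption: JSON text is the storage format.
    return json.dumps(asdict(conversation))


def resume(saved: str) -> Conversation:
    # system, tools, and messages come back with the values they had.
    return Conversation(**json.loads(saved))


def fork(conversation: Conversation, instruction: str) -> Conversation:
    # Assumes Claude's turn is last. The branch shares the history so far.
    branch = copy.deepcopy(conversation)
    branch.messages.append({"role": "user", "content": instruction})
    return branch
```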

## Remove secrets, personal data, or injected text

Safety and privacy come before keeping thinking valid. If a message holds a secret or personal data you must delete, remove that text. Remove it from every message and summary that repeats it, too.

For a tool result with injected instructions, replace its content with a short note such as “Removed.” Keep the `tool_result` block itself, because its `tool_use` needs one. If a [compaction block](https://platform.claude.com/docs/en/build-with-claude/compaction) holds the text, delete the block, and start from your own summary.

Then delete every `thinking` and `redacted_thinking` block after the first place the text appeared. If it was in `system` or `tools`, that’s all of them. Each block can repeat the text, and you can’t read or edit what’s inside. Sending `"drop_block"` isn’t enough here, because it leaves those blocks in your stored history. The conversation carries on without that reasoning.
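These steps can be sketched for a secret that appears as an exact string. The function names and the placeholder text are hypothetical. The sketch doesn’t handle compaction blocks, and it won’t find paraphrased or encoded copies.

```python
THINKING_TYPES = {"thinking", "redacted_thinking"}


def scrub(value, secret: str):
    """Replace the secret in every string inside a JSON-like value."""
    if isinstance(value, str):
        return value.replace(secret, "[removed]")  # Hypothetical placeholder.
    if isinstance(value, list):
        return [scrub(item, secret) for item in value]
    if isinstance(value, dict):
        return {key: scrub(item, secret) for key, item in value.items()}
    return value


def remove_secret(messages: list, secret: str, in_system_or_tools: bool = False) -> list:
    """Scrub the secret, and delete thinking from its first appearance onward."""
    seen = in_system_or_tools  # If True, every thinking block goes.
    cleaned = []
    for message in messages:
        content = message["content"]
        if isinstance(content, str):
            new_content = scrub(content, secret)
            seen = seen or new_content != content
        else:
            new_content = []
            for block in content:
                scrubbed = scrub(block, secret)
                seen = seen or scrubbed != block
                if seen and block["type"] in THINKING_TYPES:
                    continue  # Delete it: the encrypted reasoning can't be edited.
                new_content.append(scrubbed)
        if new_content:  # Skip a message left with no blocks.
            cleaned.append({**message, "content": new_content})
    return cleaned
```

Overwrite your stored history with the result. If the text was in `system` or `tools`, scrub those as well.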

After an injected result, later turns might already have acted on it. Check the tool calls made since, and undo what you need to.

## Technical details

### Ways code changes assistant turns

* A serializer drops block types it doesn’t know, or reorders, merges, or splits blocks. That changes what came before every later block.
* Code skips thinking blocks that look empty. If it skips all of them, Claude loses that reasoning. If it skips only some, the gap makes the thinking after it invalid.
* Your own stream parser drops a thinking block that received no text. The SDK’s stream helpers keep it.
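If you parse the stream yourself, create each block when it starts, not when its first text arrives. This sketch assumes events already decoded from JSON and handles four delta types from the Messages streaming format. The function name is hypothetical.

```python
import json


def collect_content(events) -> list:
    """Hypothetical parser: rebuild the content array from decoded stream events."""
    blocks = {}
    partial_json = {}
    for event in events:
        kind = event["type"]
        if kind == "content_block_start":
            # Create the block here, so one that never gets text still exists.
            blocks[event["index"]] = dict(event["content_block"])
        elif kind == "content_block_delta":
            index, delta = event["index"], event["delta"]
            if delta["type"] == "text_delta":
                blocks[index]["text"] += delta["text"]
            elif delta["type"] == "thinking_delta":
                blocks[index]["thinking"] += delta["thinking"]
            elif delta["type"] == "signature_delta":
                blocks[index]["signature"] = delta["signature"]
            elif delta["type"] == "input_json_delta":
                partial_json[index] = partial_json.get(index, "") + delta["partial_json"]
            else:
                # Fail loudly instead of silently losing part of a block.
                raise ValueError(f"unhandled delta type: {delta['type']}")
        elif kind == "content_block_stop":
            raw = partial_json.pop(event["index"], "")
            if raw:
                blocks[event["index"]]["input"] = json.loads(raw)
    return [blocks[index] for index in sorted(blocks)]
```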

### Leave out thinking

Claude loses the reasoning you leave out. Leave out the oldest blocks, the newest, or all of them, but none in between. Each block records the one it was produced after, so a gap makes the blocks after it invalid. Thinking blocks with no other block between them in a turn are checked together, so leave out all of them or none. Once a block is out, keep it out.

While a tool call is open, [send that turn’s thinking back](https://platform.claude.com/docs/en/build-with-claude/thinking/reference/blocks#send-thinking-blocks-back), so that Claude finishes the round with its reasoning.
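Cutting at a message boundary is one way to leave out the oldest thinking without making a gap or splitting adjacent blocks. A minimal sketch, with a hypothetical function name, assuming every assistant turn holds at least one block that isn’t thinking:

```python
THINKING_TYPES = {"thinking", "redacted_thinking"}


def drop_oldest_thinking(messages: list, keep_from: int) -> list:
    """Hypothetical helper: remove all thinking from messages before `keep_from`."""
    result = []
    for position, message in enumerate(messages):
        content = message["content"]
        if position < keep_from and isinstance(content, list):
            # Whole turns at a time, oldest first, so no gap is left behind.
            content = [block for block in content if block["type"] not in THINKING_TYPES]
        result.append({**message, "content": content})
    return result
```

Store the result as your history so the blocks stay out, and keep `keep_from` at or before any turn whose tool call is open.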

### Your instructions in a tool loop

The messages go in this order:

```json
[
  {
    "role": "assistant",
    "content": [
      { "type": "thinking", "thinking": "", "signature": "..." },
      {
        "type": "tool_use",
        "id": "toolu_01",
        "name": "run_tests",
        "input": { "path": "tests/" }
      }
    ]
  },
  {
    "role": "user",
    "content": [
      { "type": "tool_result", "tool_use_id": "toolu_01", "content": "2 failed, 48 passed" }
    ]
  },
  {
    "role": "system",
    "content": "Plan mode is off. You can edit files."
  }
]
```

### Write the tool call yourself

Declare a tool that reads files on the first request, or [add it later in a system message](https://platform.claude.com/docs/en/build-with-claude/preserved-thinking/change-tools-or-instructions#tool-changes), and have your code answer Claude’s calls to it. After the next user message, append an `assistant` message with a `tool_use` block for that tool. Directly after it, append a `user` message whose `tool_result` block has the matching `tool_use_id` and holds the file’s text. Claude answers after that:

```json
[
  { "role": "user", "content": "Run the tests again." },
  {
    "role": "assistant",
    "content": [
      {
        "type": "tool_use",
        "id": "toolu_app_agents_md_1",
        "name": "read_file",
        "input": { "path": "AGENTS.md" }
      }
    ]
  },
  {
    "role": "user",
    "content": [
      {
        "type": "tool_result",
        "tool_use_id": "toolu_app_agents_md_1",
        "content": "The file's text"
      }
    ]
  }
]
```

Leave both in place, and append a new pair, with a new `id`, for each new version.
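A minimal sketch that appends the pair, assuming the `read_file` tool from the example. The function name and the random `id` scheme are hypothetical.

```python
import uuid


def append_file_read(messages: list, path: str, text: str) -> None:
    """Hypothetical helper: deliver untrusted file text as a tool result."""
    if not messages or messages[-1]["role"] != "user":
        raise ValueError("append the pair after a user message")
    # Hypothetical id scheme: a new id for each version, generated once and stored.
    call_id = f"toolu_app_{uuid.uuid4().hex}"
    tool_use = {"type": "tool_use", "id": call_id, "name": "read_file", "input": {"path": path}}
    tool_result = {"type": "tool_result", "tool_use_id": call_id, "content": text}
    messages.append({"role": "assistant", "content": [tool_use]})
    messages.append({"role": "user", "content": [tool_result]})
```

Call it once per version. Rebuilding the pair on each request would give it a different `id` and change the history.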

### Your user’s words, and updated values, in a tool loop

If you pass on what your user typed while Claude was working, add it before you send the user message that carries the `tool_result` blocks. Make it a text block after the last `tool_result`.

A value that comes from you can go in a system message instead. After tool results, Claude Sonnet 5.5 and Claude Haiku 5.5 can ignore a user’s words in a system message as a prompt injection. Claude Sonnet 5.5 can do the same with your own instructions and reminders if they come after every tool result.

The user message with the tool results must hold only `tool_result` blocks when the turn also called a [server tool](https://platform.claude.com/docs/en/agents-and-tools/tool-use/handle-tool-calls) that has no result yet, or used programmatic tool calling. In that case, add the text to the next user message instead.
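These rules can be sketched as one function that returns the message and any text still waiting. The names are hypothetical, and `results_only` is a flag your code would set for the server tool and programmatic tool calling cases.

```python
from typing import Optional


def tool_results_message(
    results: list, user_text: Optional[str], results_only: bool
) -> tuple:
    """Hypothetical helper: return (message, text to hold for the next user message)."""
    content = list(results)
    if user_text and not results_only:
        # The user's words go after the last tool_result block.
        content.append({"type": "text", "text": user_text})
        user_text = None
    return {"role": "user", "content": content}, user_text
```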

### Models that don’t accept system messages

[Availability of mid-conversation system messages](https://platform.claude.com/docs/en/build-with-claude/mid-conversation-system-messages#feature-availability) lists the platforms and models that accept them. On those platforms, the list includes every model with preserved thinking. If you switch to a model that isn’t on the list, see [When a model doesn’t accept system messages](https://platform.claude.com/docs/en/build-with-claude/preserved-thinking#unchosen-switches-details).

### Send a reminder for one turn

Send a reminder as a [turn-scoped system message](https://platform.claude.com/docs/en/build-with-claude/mid-conversation-system-messages#turn-scoped-system-messages): set `clear_at: "next_user_message"`, and send the beta header `mid-conversation-system-clear-at-2026-08-21`. It goes after the user message that carries the `tool_result` blocks:

```json
{
  "role": "system",
  "clear_at": "next_user_message",
  "content": "Run the linter before you report that a task is done."
}
```

At the next user message, even one with only `tool_result` blocks, the API clears it, so Claude stops reading it. On Claude Sonnet 5.5, [don’t send one after every tool result](https://platform.claude.com/docs/en/build-with-claude/preserved-thinking/change-tools-or-instructions#user-words). Keep every reminder in your `messages`, cleared or not, unless it [holds something you must remove](https://platform.claude.com/docs/en/build-with-claude/preserved-thinking/change-tools-or-instructions#remove-sensitive-content). Removing or rewording one makes the thinking after it invalid.

Without the header, send a plain system message and leave it in place. It never clears, so reminders pile up. On a model that takes no system messages, use a text block in the user message.
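The three cases can be sketched together. The function and its parameters are hypothetical, and it assumes the last entry in `messages` is a user message you haven’t sent yet, with a list as its `content`.

```python
CLEAR_AT_BETA = "mid-conversation-system-clear-at-2026-08-21"


def add_reminder(messages: list, text: str, accepts_system: bool, betas: set) -> None:
    """Hypothetical helper: add a reminder in the best form available."""
    if not accepts_system:
        # Assumption: this user message is unsent, so editing it changes no history.
        messages[-1]["content"].append({"type": "text", "text": text})
    elif CLEAR_AT_BETA in betas:
        # Cleared at the next user message, but it stays in `messages`.
        messages.append({"role": "system", "clear_at": "next_user_message", "content": text})
    else:
        # Never clears, so send it sparingly.
        messages.append({"role": "system", "content": text})
```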

### Which block and beta header a tool change needs

For the platforms that take each header, see [Mid-conversation tool changes](https://platform.claude.com/docs/en/build-with-claude/mid-conversation-system-messages#mid-conversation-tool-changes).

* **If you know every tool at the start:** Declare them all on the first request, with `defer_loading: true` on those you offer later. Then name the tool in a `tool_addition` or `tool_removal` block of a system message. Beta header: `inline-tools-2026-09-15` or `mid-conversation-tool-changes-2026-07-01`.
* **If you learn of a tool later, or have one whose schema changes:** Define the tool in a `tool_addition` block of a system message. Beta header: `inline-tools-2026-09-15`.
* **If you learn of a tool later, on a platform without the `inline-tools-2026-09-15` header:** Add the tool to the end of `tools` with `defer_loading: true`, which doesn’t count as a change, then offer it by name. Beta header: `mid-conversation-tool-changes-2026-07-01`.
* **If you connect an MCP server through the MCP connector late:** Define its `mcp_toolset` in a `tool_addition` block. Beta headers: `inline-tools-2026-09-15`, plus `mcp-client-2026-09-15` or `mcp-client-2026-11-21`. For platform support and a full request, see [Add an MCP server mid-conversation](https://platform.claude.com/docs/en/build-with-claude/mid-conversation-system-messages#add-an-mcp-server-mid-conversation-beta).

If an MCP server’s tool list can change, see [Pin an MCP server’s tool list](https://platform.claude.com/docs/en/agents-and-tools/mcp-connector#pin-mcp-tool-list).

This system message offers a declared tool by name and defines another, which needs `inline-tools-2026-09-15`:

```json
{
  "role": "system",
  "content": [
    {
      "type": "tool_addition",
      "tool": { "type": "tool_reference", "name": "search_tickets" }
    },
    {
      "type": "tool_addition",
      "tool": {
        "type": "tool_definition",
        "definition": {
          "name": "get_weather",
          "description": "Get the current weather in a city.",
          "input_schema": {
            "type": "object",
            "properties": { "city": { "type": "string" } },
            "required": ["city"]
          }
        }
      }
    }
  ]
}
```
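On a platform without that header, a late tool takes two steps: add it as deferred, then offer it by name. A minimal sketch with a hypothetical function name, assuming the newest message is a user message and the request sends `mid-conversation-tool-changes-2026-07-01`:

```python
def offer_late_tool(request: dict, tool: dict) -> dict:
    """Hypothetical helper: add a deferred tool, then offer it by name."""
    # A deferred tool at the end of `tools` doesn't count as a change.
    deferred = {**tool, "defer_loading": True}
    addition = {
        "type": "tool_addition",
        "tool": {"type": "tool_reference", "name": tool["name"]},
    }
    return {
        **request,
        "tools": request["tools"] + [deferred],
        "messages": request["messages"] + [{"role": "system", "content": [addition]}],
    }
```

Keep both additions on later requests. Once the message refers to the tool, its definition is part of the prefix check.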

### Tools with `defer_loading`, and the 400 error that names it

A tool with `defer_loading: true` stays out of Claude’s context and the prefix check until a message or tool search result refers to it. Until then, adding, updating, or removing it isn’t a change. Once something refers to it, each of those is a change. Turning `defer_loading` on or off counts as changing `tools`, too.

Declare at least one tool that isn’t deferred, or the request can get a 400 error that names `defer_loading`.
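These rules can be approximated locally, which may help in tests. The function names are hypothetical, and `referenced` is an assumed set of tool names that a message or tool search result has already referred to.

```python
def checked_tools(tools: list, referenced: set) -> list:
    """Tools that count: not deferred, or deferred and already referred to."""
    return [
        tool
        for tool in tools
        if not tool.get("defer_loading", False) or tool["name"] in referenced
    ]


def changes_tools(old: list, new: list, referenced: set) -> bool:
    """Hypothetical approximation of whether an edit to `tools` counts as a change."""
    return checked_tools(old, referenced) != checked_tools(new, referenced)


def has_non_deferred_tool(tools: list) -> bool:
    """False means the request can get the 400 error that names defer_loading."""
    return any(not tool.get("defer_loading", False) for tool in tools)
```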

### Shorten or clear old results and images

Shorten or downscale a tool result or image before you first send it. If your code clears, shortens, or re-encodes something it already sent, the thinking after it becomes invalid. To clear old tool results later, including any images inside them, use context editing. Send `context_management` with an edit of type `clear_tool_uses_20250919`, and the beta header `context-management-2025-06-27`. For the full request and its options, see [Context editing](https://platform.claude.com/docs/en/build-with-claude/context-editing#tool-result-clearing).
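A minimal sketch of both parts: shorten once when you build the result, and leave later clearing to the API. The function name, the size limit, and the truncation marker are hypothetical, and the edit uses no options.

```python
# Sent with the request so the API clears old tool results.
HEADERS = {"anthropic-beta": "context-management-2025-06-27"}
CONTEXT_MANAGEMENT = {"edits": [{"type": "clear_tool_uses_20250919"}]}


def make_tool_result(tool_use_id: str, output: str, limit: int = 10_000) -> dict:
    """Hypothetical helper: shorten output before it's first sent, never after."""
    if len(output) > limit:  # The limit and marker are arbitrary choices.
        output = output[:limit] + "\n[truncated]"
    return {"type": "tool_result", "tool_use_id": tool_use_id, "content": output}
```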

### Files you send by URL

For a file you send by URL, the API compares the bytes it fetched. When a signed URL expires, a fresh URL for the same file is therefore fine. If the content behind a URL can change, send a `file_id` or base64 from the first request.
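For example, you could download a changeable file once and store its bytes in the message. This sketch assumes a PDF sent as a `document` block, and the function name is hypothetical.

```python
import base64


def pdf_block(data: bytes) -> dict:
    """Hypothetical helper: pin a PDF's bytes in the message itself."""
    return {
        "type": "document",
        "source": {
            "type": "base64",
            "media_type": "application/pdf",
            # Encode once and store the block; don't download the file again.
            "data": base64.standard_b64encode(data).decode("ascii"),
        },
    }
```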

### If your own code summarizes or cuts older turns

After your own summary or cut, a kept turn’s thinking fails the [prefix check](https://platform.claude.com/docs/en/build-with-claude/preserved-thinking/prefix-checks#prefix-check), because the messages it followed are gone. Remove that thinking, or [send `"drop_block"`](https://platform.claude.com/docs/en/build-with-claude/preserved-thinking/prefix-checks#preserved-thinking-controls). Claude still reads the rest of the turn.
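A minimal sketch of removing the thinking yourself. The function names are hypothetical. It assumes the kept messages start with an assistant turn, so no `tool_result` loses its `tool_use`, and that each assistant turn holds a block that isn’t thinking.

```python
THINKING_TYPES = {"thinking", "redacted_thinking"}


def strip_thinking(message: dict) -> dict:
    """Return the message without its thinking blocks."""
    content = message["content"]
    if isinstance(content, str):
        return message
    kept = [block for block in content if block["type"] not in THINKING_TYPES]
    return {**message, "content": kept}


def restart_from_summary(summary: str, kept_messages: list) -> list:
    """Hypothetical helper: your summary first, then the kept turns without thinking."""
    # Assumption: kept_messages[0] is an assistant turn.
    return [{"role": "user", "content": summary}] + [
        strip_thinking(message) for message in kept_messages
    ]
```

Store the result as the new history. Thinking that Claude produces after it stays valid until the next cut.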

### Libraries, proxies, and gateways

If other people’s requests pass through your code, your rewrites change their history, and they might not be able to see or fix those changes. Don’t hide the 400 error. If you recover for the caller, say so, because their history still holds the change.

* Pass the `anthropic-beta` header and `thinking.block_binding` through as sent. If your gateway allows only known fields, add `thinking.block_binding` and the `thinking-binding-controls-2026-08-01` beta in that header, or your users can’t choose `"drop_block"`.
* Don’t forward `thinking.block_binding` after removing the beta header. That request gets a 400 error.
* Return thinking blocks whose text is empty, and the `input_transformations` array, to the caller.
* Leave a `role: "system"` message where it is. Moving it into `system` makes the thinking already in the conversation invalid.
* Test with [`prefix_mismatch_behavior`](https://platform.claude.com/docs/en/build-with-claude/preserved-thinking/prefix-checks#preserved-thinking-controls) set to `"error"`, which gives the error on every model with preserved thinking.
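A gateway test can compare what came in with what went out. This sketch covers the request side only. The function name and the `headers` and `body` layout are hypothetical, header names are assumed to be lowercase, and `block_binding` is treated as an opaque value.

```python
def forwarding_problems(received: dict, forwarded: dict) -> list:
    """Hypothetical test helper: list what the gateway changed in a request."""
    problems = []
    # Assumption: each request is {"headers": {...}, "body": {...}}, names lowercased.
    if received["headers"].get("anthropic-beta") != forwarded["headers"].get("anthropic-beta"):
        problems.append("anthropic-beta")
    bindings = [
        request["body"].get("thinking", {}).get("block_binding")
        for request in (received, forwarded)
    ]
    if bindings[0] != bindings[1]:
        problems.append("thinking.block_binding")
    # Moving a system message into `system` shows up in two of these fields.
    for name in ("system", "tools", "messages"):
        if received["body"].get(name) != forwarded["body"].get(name):
            problems.append(name)
    return problems
```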

## Next steps

<CardGroup cols={2}>
  <Card title="Preserved thinking" icon="book" href="https://platform.claude.com/docs/en/build-with-claude/preserved-thinking">
    What preserved thinking is, what a thinking block is tied to, and switching models or accounts.
  </Card>

  <Card title="Fix a thinking block bound to a different conversation" icon="wrench" href="https://platform.claude.com/docs/en/build-with-claude/preserved-thinking/fix-bound-to-a-different-conversation">
    Recover a failing conversation, and see what dropping thinking costs.
  </Card>

  <Card title="Mid-conversation system messages and tool changes" icon="message" href="https://platform.claude.com/docs/en/build-with-claude/mid-conversation-system-messages">
    Where system messages and tool changes go, and which models and platforms take them.
  </Card>
</CardGroup>