---
title: Fix a thinking block bound to a different conversation
url: https://platform.claude.com/docs/en/build-with-claude/preserved-thinking/fix-bound-to-a-different-conversation
description: Get a conversation going again after the 400 error that says a thinking block is bound to a different conversation, find what your code changed, and test that the change is gone.
featureMetadata:
  status: stable
  supportedModels:
    - claude-fable-5-2
    - claude-mythos-5-2
    - claude-fable-5-1
    - claude-mythos-5-1
    - claude-opus-5-6
    - claude-opus-5-5
    - claude-sonnet-5-6
    - claude-sonnet-5-5
    - claude-haiku-5-5
  supportedPlatforms:
    Claude API: stable
    Amazon Bedrock: stable
    Amazon Bedrock (bedrock-runtime): stable
    Claude Platform on AWS: stable
    Claude Models on Google Cloud (Anthropic managed): stable
    Claude Models on Google Cloud (Google managed): stable
    Microsoft Foundry: stable
---

When a request fails with this 400 error, sending the same request again can’t work, because your history still holds what your code changed. Send `"drop_block"` to [stop the errors now](https://platform.claude.com/docs/en/build-with-claude/preserved-thinking/fix-bound-to-a-different-conversation#prefix-mismatch-error). The long-term fix is to make your code [append-only](https://platform.claude.com/docs/en/build-with-claude/preserved-thinking/prefix-checks#prefix-check).

## Error: The block is bound to a different conversation

The thinking block failed the [prefix check](https://platform.claude.com/docs/en/build-with-claude/preserved-thinking/prefix-checks#prefix-check): something before it changed after Claude produced it (see [What counts as a change](https://platform.claude.com/docs/en/build-with-claude/preserved-thinking/prefix-checks#what-counts-as-an-edit)), or a thinking block between others was left out or moved. The error looks like this, and can go on to [name what changed](https://platform.claude.com/docs/en/build-with-claude/preserved-thinking/fix-bound-to-a-different-conversation#prefix-mismatch-error-details):

```text wrap
messages.1.content.0: Invalid `signature` in `thinking` block. The block is bound to a different conversation. Remove the block, or set `thinking.block_binding.prefix_mismatch_behavior` to "drop_block".
```

“A different conversation” means different content before the block: the [prefix check](https://platform.claude.com/docs/en/build-with-claude/preserved-thinking/prefix-checks#prefix-check) doesn’t compare sessions or users. The error message says to remove the block, but [removing only that block isn’t enough](https://platform.claude.com/docs/en/build-with-claude/preserved-thinking/fix-bound-to-a-different-conversation#remove-by-hand). [Other errors](https://platform.claude.com/docs/en/build-with-claude/preserved-thinking/fix-bound-to-a-different-conversation#similar-errors) can look similar.

If the app isn’t yours, start a new conversation and tell its maintainer. If you [removed a secret, personal data, or injected text](https://platform.claude.com/docs/en/build-with-claude/preserved-thinking/change-tools-or-instructions#remove-sensitive-content), or your requests [turn thinking off](https://platform.claude.com/docs/en/build-with-claude/thinking/turn-off), [remove the thinking by hand](https://platform.claude.com/docs/en/build-with-claude/preserved-thinking/fix-bound-to-a-different-conversation#remove-by-hand) instead of following step 1.

<Steps>
  <Step title="Stop the errors now">
    Set `thinking.block_binding.prefix_mismatch_behavior` to `"drop_block"`, and send the [beta header](https://platform.claude.com/docs/en/api/beta-headers#beta-features-on-other-platforms) `anthropic-beta: thinking-binding-controls-2026-08-01`. Do this on every later request in the conversation, because the API doesn’t store the setting between requests. A saved conversation still holds the change, even after you fix your code, so store the setting with it. Set `type` to `"adaptive"`, as shown:

    ```json
    {
      "thinking": {
        "type": "adaptive",
        "block_binding": {
          "prefix_mismatch_behavior": "drop_block"
        }
      }
    }
    ```

    In the SDK, call the beta Messages method and pass the beta name in its `betas` parameter, as [the test program](https://platform.claude.com/docs/en/build-with-claude/preserved-thinking/fix-bound-to-a-different-conversation#how-to-tell-whether-your-integration-is-impacted-details) does. If the error [still asks for the header](https://platform.claude.com/docs/en/build-with-claude/preserved-thinking/fix-bound-to-a-different-conversation#setting-not-received), the header didn’t reach the API.

    The setting stops the errors by dropping the invalid thinking, but it [can cost more](https://platform.claude.com/docs/en/build-with-claude/preserved-thinking/fix-bound-to-a-different-conversation#drop-block-cost) and can affect output quality and latency. The next request succeeds, and the `input_transformations` array in its response lists each block the API dropped.

    If your requests don’t set the `thinking` parameter, adding it changes nothing else, because [models with preserved thinking](https://platform.claude.com/docs/en/build-with-claude/preserved-thinking/prefix-checks#outcomes) think adaptively by default.
  </Step>

  <Step title="Long-term fix">
    Make your integration append-only:

    1. Find the change. The error can name it. To find where your code makes it, run `claude update`, then run `/claude-api preserved-thinking-migration` in Claude Code in your code’s repository. Or [look by hand](https://platform.claude.com/docs/en/build-with-claude/preserved-thinking/fix-bound-to-a-different-conversation#find-the-change-details).
    2. Stop making the change, or new conversations can get the error too. [Send an update at the end instead](https://platform.claude.com/docs/en/build-with-claude/preserved-thinking/change-tools-or-instructions).
    3. Keep sending each running conversation the `system` and `tools` of [its last successful request](https://platform.claude.com/docs/en/build-with-claude/preserved-thinking/change-tools-or-instructions#saved-sessions).
  </Step>
</Steps>
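The steps above can be sketched as one saved record per conversation. This is a minimal sketch, assuming you build the HTTP request yourself: `Conversation` and `build_request` are hypothetical names, and the authentication and version headers are left out.

```python
from dataclasses import dataclass, field

BETA = "thinking-binding-controls-2026-08-01"


@dataclass
class Conversation:
    """Hypothetical record of what a saved conversation needs in order to resume."""

    system: str  # From the conversation's last successful request
    tools: list  # From the conversation's last successful request
    messages: list = field(default_factory=list)
    # Saved with the conversation, because the API doesn't store it between requests
    prefix_mismatch_behavior: str = "error"


def build_request(conversation, user_text, model):
    """Hypothetical helper: return the beta header and the body of the next request."""
    headers = {"anthropic-beta": BETA}
    body = {
        "model": model,
        "max_tokens": 16000,
        "system": conversation.system,
        "tools": conversation.tools,
        "thinking": {
            "type": "adaptive",
            "block_binding": {
                "prefix_mismatch_behavior": conversation.prefix_mismatch_behavior
            },
        },
        # Append-only: earlier messages go out unchanged, and the new turn goes last
        "messages": [*conversation.messages, {"role": "user", "content": user_text}],
    }
    return headers, body


saved = Conversation(
    system="Answer briefly.", tools=[], prefix_mismatch_behavior="drop_block"
)
headers, body = build_request(saved, "How many have exactly 8?", "claude-opus-5-6")
print(body["thinking"]["block_binding"]["prefix_mismatch_behavior"])  # drop_block
```

Because `system` and `tools` come from the saved record, a deploy that changes your defaults reaches new conversations only.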

If the change was recent, you can undo it instead: put back what your code changed. The thinking from before the change is valid again. Thinking produced since then fails, so remove it or keep sending `"drop_block"`.

## What dropping thinking costs

Claude can spend more output tokens working out reasoning it can no longer read. Dropping the blocks also invalidates the prompt cache from the first dropped block onward.

When something changes on every turn, every turn loses the thinking from earlier turns, so you pay the extra cost on each one. Run evals on your own workload before you rely on `"drop_block"`.

<Frame>
  ![Four requests after a change: the first is rejected; the next three drop the old thinking and keep each new block](https://platform.claude.com/docs/images/preserved-thinking-drop-block-loss.svg)

  * Four requests
    * Request 1
      * Thinking in request 1, changed
        * thinking 1
        * thinking 2
      * 400 error
    * with drop\_block
    * Request 2
      * Thinking in request 2
        * thinking 1, dropped
        * thinking 2, dropped
        * thinking 3, new
    * Request 3
      * Thinking in request 3
        * thinking 1, dropped
        * thinking 2, dropped
        * thinking 3, kept
        * thinking 4, new
    * Request 4
      * Thinking in request 4
        * thinking 1, dropped
        * thinking 2, dropped
        * thinking 3, kept
        * thinking 4, kept
        * thinking 5, new
  * Key
    * thinking, dropped
    * thinking, kept
    * new
    * a change by your code
</Frame>
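A toy model shows how a one-time change differs from a change on every turn. It assumes that only the system prompt changes, that each request produces one thinking block, and that a block is dropped when the prompt differs from the one it was produced under. That is a simplification, not how the API implements the check, and `dropped_per_request` is a hypothetical name.

```python
def dropped_per_request(earlier_prompts, request_prompts):
    """Toy model (assumption): list the thinking blocks each request drops.

    earlier_prompts holds the system prompt each existing block was produced under.
    request_prompts holds the system prompt each new request sends.
    """
    produced_under = list(earlier_prompts)
    dropped = []
    for prompt in request_prompts:
        # A block is dropped when the prompt before it is no longer the one it saw
        dropped.append(
            [
                number
                for number, seen in enumerate(produced_under, start=1)
                if seen != prompt
            ]
        )
        # The response adds one new block, produced under the current prompt
        produced_under.append(prompt)
    return dropped


one_change = dropped_per_request(["v1", "v1"], ["v2", "v2", "v2"])
every_turn = dropped_per_request(["v1", "v1"], ["v2", "v3", "v4"])
print(one_change)  # [[1, 2], [1, 2], [1, 2]]
print(every_turn)  # [[1, 2], [1, 2, 3], [1, 2, 3, 4]]
```

The first result matches requests 2 to 4 in the figure: the same two blocks stay dropped and newer ones are kept. In the second, no block survives to the next request.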

Use `"drop_block"` to keep existing conversations going while they hold a change you’re fixing, and for a planned drop, such as [after your own summary](https://platform.claude.com/docs/en/build-with-claude/compaction-thinking-blocks#own-summary). Don’t leave it on to hide a change your code keeps making. You can [stop sending it](https://platform.claude.com/docs/en/build-with-claude/preserved-thinking/fix-bound-to-a-different-conversation#drop-block-cost-details) once the invalid blocks are out of the history.

## Find what your code changed

The change is before the first block that the API names. The 400 error can say what changed, such as `system`, `tools`, a missing thinking block, or the first message that differs. If you have no error, or the error doesn’t say what changed, [start from what you have](https://platform.claude.com/docs/en/build-with-claude/preserved-thinking/fix-bound-to-a-different-conversation#find-the-change-details), such as a `prefix_binding_mismatch` entry or a rise in output tokens.

## Test your code for prefix check failures

You can trust a test only after you’ve seen it fail. First, through your own code, run a session that makes Claude think, and change something on purpose. Send `"drop_block"` for this step, so the response lists every invalid block instead of stopping at the first, as [five steps and a program](https://platform.claude.com/docs/en/build-with-claude/preserved-thinking/fix-bound-to-a-different-conversation#how-to-tell-whether-your-integration-is-impacted-details) show.

Then take that change out, and run your real sessions. On every request, send the beta header `thinking-binding-controls-2026-08-01`, and set [`prefix_mismatch_behavior`](https://platform.claude.com/docs/en/build-with-claude/preserved-thinking/prefix-checks#preserved-thinking-controls) to `"error"`, so a change your code makes in those sessions fails the build with the 400 error.

Test sessions that compact, add tools late, change instructions, [switch models](https://platform.claude.com/docs/en/build-with-claude/preserved-thinking#switching-models), or resume: plain turns don’t reach that code.

A clean run has no `prefix_binding_mismatch` entry and no error. It shows only that the blocks it checked are valid, in the sessions you ran. It proves nothing if:

* the session had no thinking blocks
* your code removes all thinking, or the model doesn’t have preserved thinking
* you didn’t send the beta header, and [the model might let failing blocks through](https://platform.claude.com/docs/en/build-with-claude/preserved-thinking/prefix-checks#outcomes) without an error
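Your test suite can check these conditions before it reports a clean run. This minimal sketch assumes you record each exchange as a dictionary with `headers`, `body`, and `response` keys. That layout, `gaps_in_run`, and the set of models you pass in are all hypothetical.

```python
BETA = "thinking-binding-controls-2026-08-01"


def has_thinking(content):
    """Return True when content is a list of blocks that holds a thinking block."""
    return isinstance(content, list) and any(
        block.get("type") == "thinking" for block in content
    )


def gaps_in_run(exchanges, preserved_thinking_models):
    """Hypothetical helper: list the reasons a clean run would prove nothing."""
    gaps = []
    if not any(has_thinking(e["response"]["content"]) for e in exchanges):
        gaps.append("no response had a thinking block")
    sent = [message for e in exchanges for message in e["body"]["messages"]]
    if not any(has_thinking(message["content"]) for message in sent):
        gaps.append("no request sent thinking back")
    if any(e["body"]["model"] not in preserved_thinking_models for e in exchanges):
        gaps.append("a model without preserved thinking was used")
    for e in exchanges:
        # The header can carry several comma-separated beta names
        betas = [v.strip() for v in e["headers"].get("anthropic-beta", "").split(",")]
        if BETA not in betas:
            gaps.append("a request had no beta header")
            break
    return gaps


# Made-up one-turn run: Claude thought, but no later request sent the block back
run = [
    {
        "headers": {"anthropic-beta": BETA},
        "body": {
            "model": "claude-opus-5-6",
            "messages": [{"role": "user", "content": "Hello"}],
        },
        "response": {"content": [{"type": "thinking"}, {"type": "text"}]},
    }
]
print(gaps_in_run(run, {"claude-opus-5-6"}))  # ['no request sent thinking back']
```

Treat a non-empty list as an inconclusive run rather than a pass.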

## Watch production, and find reasoning lost with no error

Log each 400 error, and [handle it in code](https://platform.claude.com/docs/en/build-with-claude/preserved-thinking/fix-bound-to-a-different-conversation#handle-the-error-in-code) so the conversation carries on. If you leave `prefix_mismatch_behavior` unset instead, [watch production traffic](https://platform.claude.com/docs/en/build-with-claude/preserved-thinking/prefix-checks#watch-production-traffic) for failing thinking that reached Claude.

Reasoning can be lost with no error through `"drop_block"`, a batch item, a model switch, a move to [another account](https://platform.claude.com/docs/en/build-with-claude/preserved-thinking#account-bound-thinking), or code that sends no thinking back. With the beta header, each of these except the last leaves an `input_transformations` entry. For the last one, check that your requests hold `thinking` blocks.
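One way to watch for both kinds of loss is to count them per request. This sketch assumes the request and response bodies are parsed JSON. The `silent_losses` function and the `no_thinking_sent_back` label are hypothetical, not part of the API.

```python
from collections import Counter


def silent_losses(request_body, response_body):
    """Hypothetical helper: count signs of lost reasoning in one exchange."""
    entries = response_body.get("input_transformations") or []
    counts = Counter(
        entry["reason"] for entry in entries if entry.get("type") == "thinking_dropped"
    )

    assistant_turns = [
        message for message in request_body["messages"] if message["role"] == "assistant"
    ]
    sent_back = any(
        block.get("type") == "thinking"
        for message in assistant_turns
        if isinstance(message["content"], list)
        for block in message["content"]
    )
    # The API leaves no entry for thinking it never received, so check the request
    if assistant_turns and not sent_back:
        counts["no_thinking_sent_back"] += 1  # Hypothetical label
    return counts


request = {
    "messages": [
        {"role": "user", "content": "First question"},
        {"role": "assistant", "content": [{"type": "text", "text": "First answer"}]},
        {"role": "user", "content": "Second question"},
    ]
}
losses = silent_losses(request, {"input_transformations": []})
print(dict(losses))  # {'no_thinking_sent_back': 1}
```

Claude can skip thinking on an easy prompt, so a single `no_thinking_sent_back` count is only a hint. Look at how often it appears across your traffic.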

## Technical details

### What else the error message can say

Where the API can tell what changed, the error message goes on to name it: `system`, `tools`, the first message or block that differs, content that is missing or new, or an earlier thinking block that is missing or out of order, for example. The wording of that sentence can change, so don’t match on it. If the request had no beta header, the error message adds this sentence:

```text wrap
That setting requires the `thinking-binding-controls-2026-08-01` value in the `anthropic-beta` header.
```

### The error still asks for the header, or says `Extra inputs are not permitted`

If the error still asks for the header, the header didn’t reach the API: a proxy or library might have removed it. A different error, ending in `block_binding: Extra inputs are not permitted`, means either that the header didn’t reach the API or that thinking is off.

### Remove the invalid thinking by hand

Use this where you can’t send the setting, or in one of these cases:

* After you removed a secret, personal data, or injected text, because `"drop_block"` leaves the thinking in your stored history.
* When thinking is off (`"disabled"` or `"between_tools"`), because `"drop_block"` needs `"adaptive"`, which would turn thinking on and add output tokens.

To remove the thinking:

1. Remove the block the error names, and every `thinking` and [`redacted_thinking`](https://platform.claude.com/docs/en/build-with-claude/thinking/reference/blocks#redacted-thinking-blocks) block after it. Otherwise, the same error comes back and names the next invalid block. If your history holds `role: "system"` messages, or two messages of the same role in a row, remove every `thinking` and `redacted_thinking` block instead. The error counts such a message as part of the message before it, so the position it names can be lower than the index in your array. The `path` of an `input_transformations` entry counts every message separately.
2. Keep every other block, and send the request again. Don’t put the removed blocks back.
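These steps can be sketched as a function over your stored history. It assumes messages are plain dictionaries, that the error message starts with the block’s position as in the example error, and that every assistant message has at least one block that isn’t thinking. The function names are hypothetical.

```python
import re

THINKING_TYPES = {"thinking", "redacted_thinking"}


def error_position_is_reliable(messages):
    """Return False when the error's position can be lower than the array index."""
    roles = [message["role"] for message in messages]
    return "system" not in roles and all(a != b for a, b in zip(roles, roles[1:]))


def remove_invalid_thinking(messages, error_message):
    """Hypothetical helper: return a copy without the named block or later thinking."""
    # Assumption: the message starts with the position, such as messages.1.content.0
    match = re.match(r"messages\.(\d+)\.content\.(\d+)", error_message)
    if match and error_position_is_reliable(messages):
        start = (int(match[1]), int(match[2]))
    else:
        start = (0, 0)  # No position to trust, so remove all thinking

    cleaned = []
    for message_index, message in enumerate(messages):
        content = message["content"]
        if isinstance(content, list):
            content = [
                block
                for block_index, block in enumerate(content)
                if block["type"] not in THINKING_TYPES
                or (message_index, block_index) < start
            ]
        cleaned.append({**message, "content": content})
    return cleaned


history = [
    {"role": "user", "content": "Q1"},
    {"role": "assistant", "content": [{"type": "thinking"}, {"type": "text"}]},
    {"role": "user", "content": "Q2"},
    {"role": "assistant", "content": [{"type": "thinking"}, {"type": "text"}]},
]
cleaned = remove_invalid_thinking(history, "messages.3.content.0: Invalid `signature`")
print([len(cleaned[1]["content"]), len(cleaned[3]["content"])])  # [2, 1]
```

Store the cleaned history in place of the old one, so the removed blocks don’t come back on a later request.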

### Errors that look like this one

These errors don’t say that the block is bound to a different conversation, and setting `prefix_mismatch_behavior` might not clear them:

* A message that stops after “Invalid `signature` in `thinking` block” or says “cannot be modified”: [Thinking troubleshooting](https://platform.claude.com/docs/en/build-with-claude/thinking-troubleshooting)
* A message about `budget_tokens`: [Extended thinking troubleshooting](https://platform.claude.com/docs/en/build-with-claude/extended-thinking/troubleshooting)
* A message about `temperature` or a prefilled reply: [Other request fields](https://platform.claude.com/docs/en/build-with-claude/thinking/reference/configuration#other-request-fields)

### When you can stop sending `"drop_block"`

To stop sending `"drop_block"`, remove the blocks it drops from your stored history, and keep the thinking produced since. If nothing else has changed, the conversation then passes with `"error"`.
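The `input_transformations` entries give the position of each dropped block, so they can drive the cleanup. This minimal sketch assumes parsed JSON, paths of the form `messages.N.content.M`, and a history you only appended to since the request that returned the entries. `remove_dropped_blocks` is a hypothetical name.

```python
def remove_dropped_blocks(messages, entries):
    """Hypothetical helper: return a copy without the blocks that failed the prefix check."""
    dropped = set()
    for entry in entries:
        if (
            entry["type"] == "thinking_dropped"
            and entry["reason"] == "prefix_binding_mismatch"
        ):
            # Assumption: the path always looks like messages.1.content.0
            _, message_index, _, block_index = entry["path"].split(".")
            dropped.add((int(message_index), int(block_index)))

    cleaned = []
    for message_index, message in enumerate(messages):
        content = message["content"]
        if isinstance(content, list):
            content = [
                block
                for block_index, block in enumerate(content)
                if (message_index, block_index) not in dropped
            ]
        cleaned.append({**message, "content": content})
    return cleaned


history = [
    {"role": "user", "content": "Q1"},
    {"role": "assistant", "content": [{"type": "thinking"}, {"type": "text"}]},
    {"role": "user", "content": "Q2"},
    {"role": "assistant", "content": [{"type": "thinking"}, {"type": "text"}]},
]
entries = [
    {
        "type": "thinking_dropped",
        "path": "messages.1.content.0",
        "reason": "prefix_binding_mismatch",
    }
]
cleaned = remove_dropped_blocks(history, entries)
print([len(cleaned[1]["content"]), len(cleaned[3]["content"])])  # [1, 2]
```

The sketch leaves blocks that were dropped for another reason, such as a model switch, where they are.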

### Handle the error in code

To handle the error in code, send the beta header and `"error"` on every request, so a failure is a 400 error on every model. When it comes, switch that conversation alone to `"drop_block"` for every later request, store that choice with it, send again once, and log the error. If the same error comes back, the setting didn’t reach the API: see [The error still asks for the header, or says `Extra inputs are not permitted`](https://platform.claude.com/docs/en/build-with-claude/preserved-thinking/fix-bound-to-a-different-conversation#setting-not-received).

Your code has to recognize this error by its `message` field, which is an exception to the general advice not to match an error’s text. Every 400 error has the type `invalid_request_error`, and this one has no `error.details.error_code`, so nothing else identifies it. Match only on “The block is bound to a different conversation”, because the rest of the message can change.
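A minimal sketch of that flow follows. `BadRequest`, `send`, and `save` are hypothetical stand-ins for your client’s 400 exception, your call to the API (which sends the beta header), and your storage layer.

```python
import logging

logger = logging.getLogger(__name__)

BOUND_ERROR = "The block is bound to a different conversation"


class BadRequest(Exception):
    """Hypothetical stand-in for your client's 400 error."""

    def __init__(self, message):
        super().__init__(message)
        self.message = message


def send_with_recovery(conversation, send, save):
    """Send once, and retry once with "drop_block" after the binding error."""
    behavior = conversation.get("prefix_mismatch_behavior", "error")
    try:
        return send(conversation["messages"], behavior)
    except BadRequest as error:
        # Raise other 400 errors, and this one if "drop_block" was already set
        if BOUND_ERROR not in error.message or behavior == "drop_block":
            raise
        logger.warning("Thinking block failed the prefix check: %s", error.message)

    # Switch this conversation alone, and store the choice for every later request
    conversation["prefix_mismatch_behavior"] = "drop_block"
    save(conversation)
    # A second failure propagates, so there is no retry loop
    return send(conversation["messages"], "drop_block")


def fake_send(messages, behavior):
    """Hypothetical API call that rejects the history unless thinking is dropped."""
    if behavior == "error":
        raise BadRequest(f"messages.1.content.0: {BOUND_ERROR}.")
    return "ok"


saved = []
conversation = {"messages": []}
print(send_with_recovery(conversation, fake_send, saved.append))  # ok
```

Saving before the retry means the choice survives even if the second request fails for an unrelated reason.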

### You have no error, or one that doesn’t say what changed

* **The 400 error, and it names no change:** Compare the requests yourself. One cause is a compaction block sent without removing the messages it summarizes.

* **A `prefix_binding_mismatch` entry:** Compare `system`, `tools`, and `messages` up to the first entry’s `path` with the conversation as it was when that block was produced. If every block is listed, start with `system` and `tools`.

  If nothing differs, look for [an image or document URL whose content changed](https://platform.claude.com/docs/en/build-with-claude/preserved-thinking/change-tools-or-instructions#files-by-id), an MCP server’s changed tool list (see [Pin an MCP server’s tool list](https://platform.claude.com/docs/en/agents-and-tools/mcp-connector#pin-mcp-tool-list)), or a thinking block left out, moved, or put back. Without request logs, send the request again with `"error"`, and read the sentence that says what differs, if there is one.

* **A proxy or library that isn’t yours, in between:** Compare what it sends with what you sent, and point its maintainer to [Libraries, proxies, and gateways](https://platform.claude.com/docs/en/build-with-claude/preserved-thinking/change-tools-or-instructions#libraries-proxies-gateways).

* **Only a suspicion, and no Claude Code:** Capture the request bodies of a conversation that includes a compaction or a tool change. Compare each request with the one before it, leaving out its new turns.
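Comparing requests can be sketched as a walk over captured bodies. This assumes parsed JSON in the order you sent it, and uses plain equality in place of the API’s own check, so it might flag a difference the API ignores. The function names are hypothetical.

```python
def first_difference(previous, current):
    """Hypothetical helper: name the first part of previous that current changed."""
    for key in ("system", "tools"):
        if previous.get(key) != current.get(key):
            return key
    new_messages = current["messages"]
    # Only positions the earlier request held are compared, so new turns are left out
    for index, message in enumerate(previous["messages"]):
        if index >= len(new_messages) or new_messages[index] != message:
            return f"messages.{index}"
    return None


def find_changes(bodies):
    """Return (request number, location) for each request that isn't append-only."""
    changes = []
    for number, (previous, current) in enumerate(zip(bodies, bodies[1:]), start=2):
        location = first_difference(previous, current)
        if location is not None:
            changes.append((number, location))
    return changes


q1 = {"role": "user", "content": "Q1"}
a1 = {"role": "assistant", "content": "A1"}
q2 = {"role": "user", "content": "Q2"}
bodies = [
    {"messages": [q1]},
    {"messages": [q1, a1, q2]},
    {"system": "Answer briefly.", "messages": [q1, a1, q2]},
]
print(find_changes(bodies))  # [(3, 'system')]
```

Equality on the bodies can’t see a change outside them, such as new content behind the same image URL.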

### Five steps for a test that can fail, and a program that runs them

1. In your own code, send the beta header and `"drop_block"` on each request of a session, to a [model with preserved thinking](https://platform.claude.com/docs/en/build-with-claude/preserved-thinking/prefix-checks#outcomes).
2. Use prompts that make Claude think, and check that the first response has a `thinking` block. With adaptive thinking, Claude can skip thinking on an easy prompt.
3. Fail only on an `input_transformations` entry whose reason is `prefix_binding_mismatch`. A test that requires an empty array also fails after a model switch, because entries with `model_binding_mismatch` or `organization_binding_mismatch` are expected then.
4. Change something on purpose, such as adding a `system` prompt on the third request only.
5. Check that `input_transformations` lists the thinking blocks that sit after the change. If it lists none, check that the history holds a thinking block.

This program does steps 1, 2, 4, and 5. It prints how many thinking blocks and `input_transformations` entries each response has, then the type, path, and reason of each `thinking_dropped` entry. The reason is what step 3 checks:

<CodeGroup exclude="shell:cURL, shell:CLI">
  <CodeGroupItem language="cURL">
    This workflow needs more logic than a single shell command. Use the [Anthropic SDK](https://platform.claude.com/docs/en/cli-sdks-libraries/overview) to run it.
  </CodeGroupItem>

  <CodeGroupItem language="CLI">
    This workflow needs more logic than a single shell command. Use the [Anthropic SDK](https://platform.claude.com/docs/en/cli-sdks-libraries/overview) to run it.
  </CodeGroupItem>

  ```python Python
  import anthropic

  client = anthropic.Anthropic()

  user_turns = [
      "How many positive integers below 500 have exactly 6 positive divisors?",
      "How many have exactly 8?",
      "How many have exactly 10?",
  ]

  messages = []
  for turn, user_turn in enumerate(user_turns, start=1):
      messages.append({"role": "user", "content": user_turn})
      response = client.beta.messages.create(
          model="claude-opus-5-6",
          max_tokens=16000,
          thinking={
              "type": "adaptive",
              "block_binding": {"prefix_mismatch_behavior": "drop_block"},
          },
          # Only the last request adds a system prompt, which changes the prefix on purpose
          system="Answer briefly." if turn == len(user_turns) else anthropic.omit,
          messages=messages,
          betas=["thinking-binding-controls-2026-08-01"],
      )
      messages.append({"role": "assistant", "content": response.content})
      thinking_blocks = sum(block.type == "thinking" for block in response.content)
      entries = response.input_transformations or []
      print(f"thinking blocks: {thinking_blocks}, entries: {len(entries)}")
      for entry in entries:
          if entry.type == "thinking_dropped":
              print(entry.type, entry.path, entry.reason)
  ```

  ```typescript TypeScript
  import Anthropic from "@anthropic-ai/sdk";

  const client = new Anthropic();

  const userTurns = [
    "How many positive integers below 500 have exactly 6 positive divisors?",
    "How many have exactly 8?",
    "How many have exactly 10?"
  ];

  const messages: Anthropic.Beta.BetaMessageParam[] = [];
  for (const [turnIndex, userTurn] of userTurns.entries()) {
    messages.push({ role: "user", content: userTurn });
    const response = await client.beta.messages.create({
      model: "claude-opus-5-6",
      max_tokens: 16000,
      thinking: {
        type: "adaptive",
        block_binding: { prefix_mismatch_behavior: "drop_block" }
      },
      // Only the last request adds a system prompt, which changes the prefix on purpose
      system: turnIndex === userTurns.length - 1 ? "Answer briefly." : undefined,
      messages,
      betas: ["thinking-binding-controls-2026-08-01"]
    });
    messages.push({ role: "assistant", content: response.content });
    const thinkingBlocks = response.content.filter((block) => block.type === "thinking");
    const entries = response.input_transformations ?? [];
    console.log(`thinking blocks: ${thinkingBlocks.length}, entries: ${entries.length}`);
    for (const entry of entries) {
      if (entry.type === "thinking_dropped") {
        console.log(entry.type, entry.path, entry.reason);
      }
    }
  }
  ```

  ```csharp C#
  using Anthropic;
  using Anthropic.Models.Beta;
  using Anthropic.Models.Beta.Messages;
  using Model = Anthropic.Models.Messages.Model;

  AnthropicClient client = new();

  string[] userTurns =
  [
      "How many positive integers below 500 have exactly 6 positive divisors?",
      "How many have exactly 8?",
      "How many have exactly 10?",
  ];

  List<BetaMessageParam> messages = [];
  foreach (var (turnIndex, userTurn) in userTurns.Index())
  {
      messages.Add(new BetaUserMessageParam { Content = userTurn });
      var response = await client.Beta.Messages.Create(
          new()
          {
              Model = Model.ClaudeOpus5_6,
              MaxTokens = 16000,
              Thinking = new BetaThinkingConfigAdaptive
              {
                  BlockBinding = new()
                  {
                      PrefixMismatchBehavior = BetaThinkingPrefixMismatchBehavior.DropBlock,
                  },
              },
              // Only the last request adds a system prompt, which changes the prefix on purpose
              System = turnIndex == userTurns.Length - 1 ? new("Answer briefly.") : null,
              Messages = messages,
              Betas = [AnthropicBeta.ThinkingBindingControls2026_08_01],
          }
      );
      messages.Add(new BetaAssistantMessageParam
      {
          Content = response.Content.Select(block => new BetaContentBlockParam(block.Json)).ToList(),
      });
      var thinkingBlocks = response.Content.Count(block => block.TryPickThinking(out _));
      var entries = response.InputTransformations ?? [];
      Console.WriteLine($"thinking blocks: {thinkingBlocks}, entries: {entries.Count}");
      foreach (var entry in entries)
      {
          if (entry.TryPickThinkingDropped(out var dropped))
          {
              Console.WriteLine($"{dropped.Type} {dropped.Path} {dropped.Reason.Raw()}");
          }
      }
  }
  ```

  ```go Go
  package main

  import (
  	"context"
  	"fmt"
  	"log"

  	"github.com/anthropics/anthropic-sdk-go/v2"
  )

  func main() {
  	client := anthropic.NewClient()

  	userTurns := []string{
  		"How many positive integers below 500 have exactly 6 positive divisors?",
  		"How many have exactly 8?",
  		"How many have exactly 10?",
  	}

  	messages := []anthropic.BetaMessageParam{}
  	for turnIndex, userTurn := range userTurns {
  		messages = append(messages, anthropic.NewBetaUserMessage(anthropic.NewBetaTextBlock(userTurn)))
  		// Only the last request adds a system prompt, which changes the prefix on purpose
  		var system []anthropic.BetaTextBlockParam
  		if turnIndex == len(userTurns)-1 {
  			system = []anthropic.BetaTextBlockParam{{Text: "Answer briefly."}}
  		}
  		response, err := client.Beta.Messages.New(context.TODO(), anthropic.BetaMessageNewParams{
  			Model:     anthropic.ModelClaudeOpus5_6,
  			MaxTokens: 16000,
  			Thinking: anthropic.BetaThinkingConfigParamUnion{
  				OfAdaptive: &anthropic.BetaThinkingConfigAdaptiveParam{
  					BlockBinding: anthropic.BetaThinkingBlockBindingParam{
  						PrefixMismatchBehavior: anthropic.BetaThinkingPrefixMismatchBehaviorDropBlock,
  					},
  				},
  			},
  			System:   system,
  			Messages: messages,
  			Betas:    []anthropic.AnthropicBeta{anthropic.AnthropicBetaThinkingBindingControls2026_08_01},
  		})
  		if err != nil {
  			log.Fatal(err)
  		}
  		messages = append(messages, response.ToParam())
  		thinkingBlocks := 0
  		for _, block := range response.Content {
  			if block.Type == "thinking" {
  				thinkingBlocks++
  			}
  		}
  		fmt.Printf("thinking blocks: %d, entries: %d\n", thinkingBlocks, len(response.InputTransformations))
  		for _, entry := range response.InputTransformations {
  			if entry.Type == "thinking_dropped" {
  				fmt.Println(entry.Type, entry.Path, entry.Reason)
  			}
  		}
  	}
  }
  ```

  ```java Java
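  import com.anthropic.client.AnthropicClient;
  import com.anthropic.client.okhttp.AnthropicOkHttpClient;
  import com.anthropic.models.beta.AnthropicBeta;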
  import com.anthropic.models.beta.messages.BetaContentBlock;
  import com.anthropic.models.beta.messages.BetaInputTransformation;
  import com.anthropic.models.beta.messages.BetaMessage;
  import com.anthropic.models.beta.messages.BetaThinkingBlockBinding;
  import com.anthropic.models.beta.messages.BetaThinkingConfigAdaptive;
  import com.anthropic.models.beta.messages.BetaThinkingPrefixMismatchBehavior;
  import com.anthropic.models.beta.messages.MessageCreateParams;
  import com.anthropic.models.messages.Model;

  void main() {
      AnthropicClient client = AnthropicOkHttpClient.fromEnv();

      List<String> userTurns = List.of(
          "How many positive integers below 500 have exactly 6 positive divisors?",
          "How many have exactly 8?",
          "How many have exactly 10?");

      MessageCreateParams.Builder conversation = MessageCreateParams.builder()
          .model(Model.CLAUDE_OPUS_5_6)
          .maxTokens(16000L)
          .thinking(BetaThinkingConfigAdaptive.builder()
              .blockBinding(BetaThinkingBlockBinding.builder()
                  .prefixMismatchBehavior(BetaThinkingPrefixMismatchBehavior.DROP_BLOCK)
                  .build())
              .build())
          .addBeta(AnthropicBeta.THINKING_BINDING_CONTROLS_2026_08_01);

      for (int turnIndex = 0; turnIndex < userTurns.size(); turnIndex++) {
          if (turnIndex == userTurns.size() - 1) {
              // Only the last request adds a system prompt, which changes the prefix on purpose
              conversation.system("Answer briefly.");
          }
          conversation.addUserMessage(userTurns.get(turnIndex));
          BetaMessage response = client.beta().messages().create(conversation.build());
          conversation.addMessage(response);
          long thinkingBlocks = response.content().stream()
              .filter(BetaContentBlock::isThinking)
              .count();
          List<BetaInputTransformation> entries = response.inputTransformations().orElse(List.of());
          IO.println("thinking blocks: " + thinkingBlocks + ", entries: " + entries.size());
          for (BetaInputTransformation entry : entries) {
              entry.thinkingDropped().ifPresent(dropped ->
                  IO.println(entry.type() + " " + dropped.path() + " " + dropped.reason()));
          }
      }
  }
  ```

  ```php PHP
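  <?php

  // Assumes the SDK was installed with Composer in this directory
  require_once __DIR__ . '/vendor/autoload.php';

  use Anthropic\Beta\AnthropicBeta;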
  use Anthropic\Beta\Messages\BetaThinkingBlock;
  use Anthropic\Beta\Messages\BetaThinkingBlockBinding;
  use Anthropic\Beta\Messages\BetaThinkingConfigAdaptive;
  use Anthropic\Beta\Messages\BetaThinkingDroppedInputTransformation;
  use Anthropic\Beta\Messages\BetaThinkingPrefixMismatchBehavior;
  use Anthropic\Client;
  use Anthropic\Messages\Model;

  $client = new Client();

  $userTurns = [
      'How many positive integers below 500 have exactly 6 positive divisors?',
      'How many have exactly 8?',
      'How many have exactly 10?',
  ];

  $messages = [];
  foreach ($userTurns as $turnIndex => $userTurn) {
      $messages[] = ['role' => 'user', 'content' => $userTurn];
      $response = $client->beta->messages->create(
          model: Model::CLAUDE_OPUS_5_6,
          maxTokens: 16000,
          thinking: BetaThinkingConfigAdaptive::with(
              blockBinding: BetaThinkingBlockBinding::with(
                  prefixMismatchBehavior: BetaThinkingPrefixMismatchBehavior::DROP_BLOCK,
              ),
          ),
          // Only the last request adds a system prompt, which changes the prefix on purpose
          system: $turnIndex === array_key_last($userTurns) ? 'Answer briefly.' : null,
          messages: $messages,
          betas: [AnthropicBeta::THINKING_BINDING_CONTROLS_2026_08_01],
      );
      $messages[] = ['role' => 'assistant', 'content' => $response->content];
      $thinkingBlocks = array_filter(
          $response->content,
          fn ($block) => $block instanceof BetaThinkingBlock,
      );
      $entries = $response->inputTransformations ?? [];
      echo 'thinking blocks: ', count($thinkingBlocks), ', entries: ', count($entries), PHP_EOL;
      foreach ($entries as $entry) {
          if ($entry instanceof BetaThinkingDroppedInputTransformation) {
              echo $entry->type, ' ', $entry->path, ' ', $entry->reason, PHP_EOL;
          }
      }
  }
  ```

  ```ruby Ruby
  require "anthropic"

  client = Anthropic::Client.new

  user_turns = [
    "How many positive integers below 500 have exactly 6 positive divisors?",
    "How many have exactly 8?",
    "How many have exactly 10?"
  ]

  messages = []
  user_turns.each_with_index do |user_turn, turn_index|
    messages << { role: "user", content: user_turn }
    # Only the last request adds a system prompt, which changes the prefix on purpose
    system_param = (turn_index == user_turns.length - 1) ? { system_: "Answer briefly." } : {}
    response = client.beta.messages.create(
      model: Anthropic::Model::CLAUDE_OPUS_5_6,
      max_tokens: 16_000,
      thinking: {
        type: "adaptive",
        block_binding: { prefix_mismatch_behavior: "drop_block" }
      },
      messages: messages,
      betas: [Anthropic::AnthropicBeta::THINKING_BINDING_CONTROLS_2026_08_01],
      **system_param
    )
    messages << { role: "assistant", content: response.content }
    thinking_blocks = response.content.count { |block| block.is_a?(Anthropic::Beta::BetaThinkingBlock) }
    entries = response.input_transformations || []
    puts "thinking blocks: #{thinking_blocks}, entries: #{entries.length}"
    entries.each do |entry|
      if entry.is_a?(Anthropic::Beta::BetaThinkingDroppedInputTransformation)
        puts "#{entry.type} #{entry.path} #{entry.reason}"
      end
    end
  end
  ```

  ```rust Rust
  use anthropic::{
      Client,
      types::{
          beta::{
              AnthropicBeta,
              messages::{
                  BetaContentBlock, BetaInputTransformation, BetaMessageParam,
                  BetaThinkingBlockBinding, BetaThinkingConfigAdaptive,
                  BetaThinkingPrefixMismatchBehavior, MessageCreateParams,
              },
          },
          messages::Model,
      },
  };

  #[tokio::main]
  async fn main() -> anthropic::Result<()> {
      let client = Client::from_env()?;

      let user_turns = [
          "How many positive integers below 500 have exactly 6 positive divisors?",
          "How many have exactly 8?",
          "How many have exactly 10?",
      ];

      let binding = BetaThinkingBlockBinding::new()
          .prefix_mismatch_behavior(BetaThinkingPrefixMismatchBehavior::DropBlock);
      let mut params = MessageCreateParams::builder()
          .model(Model::ClaudeOpus5_6)
          .max_tokens(16_000)
          .messages([])
          .thinking(BetaThinkingConfigAdaptive::new().block_binding(binding))
          .add_beta(AnthropicBeta::ThinkingBindingControls2026_08_01)
          .build();

      for (turn, user_turn) in (1..).zip(user_turns) {
          params = params.add_message(BetaMessageParam::user(user_turn));
          // Only the last request adds a system prompt, which changes the prefix on purpose
          if turn == user_turns.len() {
              params = params.system("Answer briefly.");
          }
          let response = client.beta().messages().create(&params).await?;

          let thinking_blocks = response
              .content
              .iter()
              .filter(|block| matches!(block, BetaContentBlock::Thinking(_)))
              .count();
          let entries = response
              .input_transformations
              .as_deref()
              .unwrap_or_default();
          println!(
              "thinking blocks: {thinking_blocks}, entries: {}",
              entries.len()
          );
          for entry in entries {
              if let BetaInputTransformation::ThinkingDropped(dropped) = entry {
                  println!("{} {} {}", entry.kind(), dropped.path, dropped.reason);
              }
          }
          params = params.add_message(response);
      }
      Ok(())
  }
  ```
</CodeGroup>

```text Output wrap
thinking blocks: 1, entries: 0
thinking blocks: 1, entries: 0
thinking blocks: 1, entries: 2
thinking_dropped messages.1.content.0 prefix_binding_mismatch
thinking_dropped messages.3.content.0 prefix_binding_mismatch
```

The third request adds a system prompt ahead of both earlier thinking blocks, so both fail the prefix check and the API drops them. Claude can skip thinking on a turn, so your counts might be lower. With `"error"` in place of `"drop_block"`, the third request gets [the 400 error](https://platform.claude.com/docs/en/build-with-claude/preserved-thinking/fix-bound-to-a-different-conversation#prefix-mismatch-error) instead.
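
To see where the two paths in the output come from, here is a minimal sketch that lists the position of each thinking block in a history shaped like the third request. It makes no API call. The `thinking_paths` helper, the message text, and the signatures are hypothetical, and it assumes each assistant turn starts with one thinking block.

```ruby
# Hypothetical history with stand-in text, shaped like the third request's messages.
HISTORY = [
  { "role" => "user", "content" => "Question 1" },
  { "role" => "assistant", "content" => [
    { "type" => "thinking", "thinking" => "Reasoning 1", "signature" => "placeholder-1" },
    { "type" => "text", "text" => "Answer 1" }
  ] },
  { "role" => "user", "content" => "Question 2" },
  { "role" => "assistant", "content" => [
    { "type" => "thinking", "thinking" => "Reasoning 2", "signature" => "placeholder-2" },
    { "type" => "text", "text" => "Answer 2" }
  ] },
  { "role" => "user", "content" => "Question 3" }
].freeze

# Hypothetical helper: returns a "messages.<i>.content.<j>" path for each thinking block.
def thinking_paths(messages)
  messages.each_with_index.flat_map do |message, i|
    content = message["content"]
    next [] unless content.is_a?(Array) # String content holds no blocks.

    content.each_with_index.filter_map do |block, j|
      "messages.#{i}.content.#{j}" if block["type"] == "thinking"
    end
  end
end

puts thinking_paths(HISTORY)
# messages.1.content.0
# messages.3.content.0
```

Because the indexes start at zero and user and assistant turns alternate, the assistant turns sit at positions 1 and 3.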

### What each `input_transformations` entry means, and which are yours to fix

With the beta header, a response from a model that supports thinking includes an `input_transformations` array beside `usage`. The array is empty when the API dropped no blocks and let no invalid blocks through. When you stream, it’s in the `message_start` event’s `message`; after a mid-stream fallback, use the array in the final `message_delta` event instead. Unlike the position in the 400 error, `path` always gives the block’s place in the request as you sent it:

```json
{
  "input_transformations": [
    {
      "type": "thinking_dropped",
      "path": "messages.1.content.0",
      "reason": "prefix_binding_mismatch"
    }
  ]
}
```
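
A minimal sketch of reading the array from a stream and using `path` to look up the block in your own request. It works on events already parsed into hashes. The `final_transformations` and `block_at` helpers and the sample data are hypothetical. When a `message_delta` event carries `input_transformations`, it's a top-level key of the event.

```ruby
# Hypothetical helper: returns the array to act on once the stream ends.
def final_transformations(events)
  result = []
  events.each do |event|
    case event["type"]
    when "message_start"
      result = event.dig("message", "input_transformations") || []
    when "message_delta"
      # The array is a top-level key. When present, it replaces the earlier one.
      result = event["input_transformations"] || result
    end
  end
  result
end

# Hypothetical helper: follows a path such as "messages.1.content.0" into the request.
def block_at(request, path)
  keys = path.split(".").map { |part| part.match?(/\A\d+\z/) ? part.to_i : part }
  request.dig(*keys)
end

# Hypothetical sample data.
REQUEST = {
  "messages" => [
    { "role" => "user", "content" => "Question" },
    { "role" => "assistant", "content" => [{ "type" => "thinking", "thinking" => "Reasoning" }] }
  ]
}.freeze

EVENTS = [
  { "type" => "message_start", "message" => { "input_transformations" => [] } },
  { "type" => "message_delta", "input_transformations" => [
    { "type" => "thinking_dropped", "path" => "messages.1.content.0",
      "reason" => "model_binding_mismatch" }
  ] }
].freeze

final_transformations(EVENTS).each do |entry|
  puts "#{entry['path']} -> #{block_at(REQUEST, entry['path'])['type']}"
end
# messages.1.content.0 -> thinking
```

If no `message_delta` event carries the array, the sketch keeps the one from `message_start`.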

Read each entry’s `type` and `reason` together:

* **`thinking_dropped`, `prefix_binding_mismatch`:** What comes before this block no longer matches what the block recorded, so the API dropped it. Yours to fix: [Find what your code changed](https://platform.claude.com/docs/en/build-with-claude/preserved-thinking/fix-bound-to-a-different-conversation#find-the-change).
* **`thinking_mismatch_allowed`, `prefix_binding_mismatch`:** The same mismatch, but Claude read the block unchanged, and you’re billed for it. This entry appears only when `prefix_mismatch_behavior` is unset, on [some models](https://platform.claude.com/docs/en/build-with-claude/preserved-thinking/prefix-checks#outcomes). Yours to fix.
* **`thinking_dropped`, `model_binding_mismatch`:** The model you called can’t read blocks from the model that produced this one. Not yours to fix: [keep sending the whole conversation](https://platform.claude.com/docs/en/build-with-claude/preserved-thinking#switching-models).
* **`thinking_dropped`, `organization_binding_mismatch`:** Another account produced the block, so [the API dropped it](https://platform.claude.com/docs/en/build-with-claude/preserved-thinking#account-bound-thinking). Not yours to fix.

Ignore an entry whose `type` or `reason` you don’t recognize.
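
These rules can be sketched as a filter that keeps only the entries that are yours to fix. It reads a raw JSON response rather than SDK types. The `entries_to_fix` helper, the sample response, and its `some_future_type` and `some_future_reason` values are hypothetical.

```ruby
require "json"

# The type and reason pairs that mean your code changed the prefix.
YOURS_TO_FIX = [
  %w[thinking_dropped prefix_binding_mismatch],
  %w[thinking_mismatch_allowed prefix_binding_mismatch]
].freeze

# Hypothetical helper: model and organization mismatches, and any pair
# not listed above, are left out.
def entries_to_fix(response)
  (response["input_transformations"] || []).select do |entry|
    YOURS_TO_FIX.include?([entry["type"], entry["reason"]])
  end
end

# Hypothetical response; the last entry stands in for values you don't recognize.
RESPONSE = JSON.parse(<<~JSON)
  {
    "input_transformations": [
      {"type": "thinking_dropped", "path": "messages.1.content.0", "reason": "prefix_binding_mismatch"},
      {"type": "thinking_dropped", "path": "messages.3.content.0", "reason": "model_binding_mismatch"},
      {"type": "some_future_type", "path": "messages.5.content.0", "reason": "some_future_reason"}
    ]
  }
JSON

entries_to_fix(RESPONSE).each { |entry| puts entry["path"] }
# messages.1.content.0
```

Matching against an allowlist of pairs means a new `type` or `reason` is ignored without a code change. One way to use it is to fail a test whenever the result isn’t empty.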

### Batches and token counting

* **[Message Batches](https://platform.claude.com/docs/en/build-with-claude/batch-processing):** An item that leaves `prefix_mismatch_behavior` unset never gets the 400 error: the API drops the invalid blocks or, on [some models](https://platform.claude.com/docs/en/build-with-claude/preserved-thinking/prefix-checks#outcomes), can let them through. An item that sets `"error"` resolves as `errored` when a block fails the prefix check. Put `block_binding` in the item’s `params.thinking`.
* **[Token counting](https://platform.claude.com/docs/en/build-with-claude/token-counting):** On the Claude API, token counting can return the same 400 error and accepts `prefix_mismatch_behavior` under the same beta header. It leaves dropped blocks out of the count and returns no `input_transformations`.
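
A minimal sketch of where the setting goes in each request body. It only builds the JSON; sending it, with the beta header, is left out. The helper names and the `custom_id` value are hypothetical, and the `thinking` shape is the one shown in the JSON on this page.

```ruby
require "json"

# The thinking shape shown on this page.
def thinking_config(behavior)
  { "type" => "adaptive",
    "block_binding" => { "prefix_mismatch_behavior" => behavior } }
end

# Hypothetical helper: in a batch item, the setting sits under params.thinking.
def batch_item(custom_id, messages, behavior)
  { "custom_id" => custom_id,
    "params" => {
      "model" => "claude-opus-5-6",
      "max_tokens" => 16_000,
      "thinking" => thinking_config(behavior),
      "messages" => messages
    } }
end

# Hypothetical helper: a token counting body has thinking at the top level.
def count_tokens_body(messages, behavior)
  { "model" => "claude-opus-5-6",
    "thinking" => thinking_config(behavior),
    "messages" => messages }
end

MESSAGES = [{ "role" => "user", "content" => "How many have exactly 8?" }].freeze

# "conversation-1" is a hypothetical custom_id.
puts JSON.pretty_generate("requests" => [batch_item("conversation-1", MESSAGES, "error")])
puts JSON.pretty_generate(count_tokens_body(MESSAGES, "drop_block"))
```

Setting `"error"` on a batch item makes a failed prefix check visible as an `errored` result, which can be easier to catch than a dropped block.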

## Next steps

<CardGroup cols={2}>
  <Card title="Change tools or instructions without failing the prefix check" icon="edit" href="https://platform.claude.com/docs/en/build-with-claude/preserved-thinking/change-tools-or-instructions">
    What to send instead of each change your code makes to a conversation.
  </Card>

  <Card title="Preserved thinking" icon="book" href="https://platform.claude.com/docs/en/build-with-claude/preserved-thinking">
    What preserved thinking is, what a thinking block is tied to, and what happens when you switch models or accounts.
  </Card>

  <Card title="Thinking troubleshooting" icon="wrench" href="https://platform.claude.com/docs/en/build-with-claude/thinking-troubleshooting">
    Fixes for other thinking errors, such as a signature that doesn’t verify.
  </Card>
</CardGroup>