---
title: Prefix checks on thinking blocks
url: https://platform.claude.com/docs/en/build-with-claude/preserved-thinking/prefix-checks
description: What the prefix check compares, which models run it, what happens when a request fails it, and how to handle the 400 error and the case with no error.
featureMetadata:
  status: stable
  supportedModels:
    - claude-fable-5-2
    - claude-mythos-5-2
    - claude-fable-5-1
    - claude-mythos-5-1
    - claude-opus-5-6
    - claude-opus-5-5
    - claude-sonnet-5-6
    - claude-sonnet-5-5
    - claude-haiku-5-5
  supportedPlatforms:
    Claude API: stable
    Amazon Bedrock: stable
    Amazon Bedrock (bedrock-runtime): stable
    Claude Platform on AWS: stable
    Claude Models on Google Cloud (Anthropic managed): stable
    Claude Models on Google Cloud (Google managed): stable
    Microsoft Foundry: stable
---

Each request that sends thinking blocks back to a [model with preserved thinking](https://platform.claude.com/docs/en/build-with-claude/preserved-thinking/prefix-checks#outcomes) gets a prefix check. The check fails if `system`, `tools`, or an earlier message changed after Claude produced a block. It also fails if you left out or moved a thinking block that sits between two others.

Whether a failed prefix check returns a 400 error [depends on the model](https://platform.claude.com/docs/en/build-with-claude/preserved-thinking/prefix-checks#outcomes). The defensive approach is to [handle both cases](https://platform.claude.com/docs/en/build-with-claude/preserved-thinking/prefix-checks#handle-either-outcome).

## Who the prefix check affects

You have nothing to change if one of these is true:

* Claude Code, claude.ai, or Claude Managed Agents manages your conversation history.
* The Claude Agent SDK manages the history, and the system prompt you give the SDK stays the same.
* Your code follows [the three habits of an append-only integration](https://platform.claude.com/docs/en/build-with-claude/preserved-thinking/prefix-checks#prefix-check), and nothing rewrites its requests on the way. With the MCP connector, your code must also [pin each server’s tool list](https://platform.claude.com/docs/en/agents-and-tools/mcp-connector#pin-mcp-tool-list).
* You call no [model with preserved thinking](https://platform.claude.com/docs/en/build-with-claude/preserved-thinking/prefix-checks#outcomes).

If your requests pass through a library, proxy, or gateway, [compare what it sends with what you sent](https://platform.claude.com/docs/en/build-with-claude/preserved-thinking/fix-bound-to-a-different-conversation#find-the-change-details). If you run one, see [Libraries, proxies, and gateways](https://platform.claude.com/docs/en/build-with-claude/preserved-thinking/change-tools-or-instructions#libraries-proxies-gateways) for what to pass through.

## What must stay the same, and why

Make your integration append-only. Three habits do it:

1. Send each assistant turn back exactly as the API returned it, including thinking blocks whose text is empty.
2. Build `system` and `tools` once for each conversation, and send that copy every time.
3. Put every update in a new message at the end, and leave it there.
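
One way to enforce the three habits is to keep the history behind an object that can only append. The following is a minimal sketch, assuming content blocks are stored as plain dictionaries. The `AppendOnlyConversation` class, the `get_time` tool, and the `sig-1` signature are hypothetical.

```python
import copy


class AppendOnlyConversation:
    """Hypothetical helper: fixes system and tools, and only appends messages."""

    def __init__(self, system, tools):
        # Habit 2: copy system and tools once, so later edits by the caller can't reach them.
        self._system = copy.deepcopy(system)
        self._tools = copy.deepcopy(tools)
        self._messages = []

    def add_user(self, content):
        # Habit 3: every update is a new message at the end.
        self._messages.append({"role": "user", "content": copy.deepcopy(content)})

    def add_assistant(self, blocks):
        # Habit 1: keep every block, including thinking blocks whose text is empty.
        self._messages.append({"role": "assistant", "content": copy.deepcopy(blocks)})

    def request_fields(self):
        # Return a copy, so code that builds the request can't edit the stored history.
        return copy.deepcopy(
            {"system": self._system, "tools": self._tools, "messages": self._messages}
        )


# Hypothetical tool and signature, for illustration only.
tools = [
    {"name": "get_time", "description": "Returns the time.", "input_schema": {"type": "object"}}
]
conversation = AppendOnlyConversation("You are a scheduling assistant.", tools)
conversation.add_user("When is my next free slot?")
conversation.add_assistant(
    [
        {"type": "thinking", "thinking": "", "signature": "sig-1"},
        {"type": "text", "text": "Tomorrow at 10:00."},
    ]
)
tools[0]["description"] = "Edited later."  # Doesn't reach the stored copy.
```

The class has no method that edits or deletes a message, so the only change a caller can make is one that keeps earlier thinking valid.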

Each thinking block reasons about exactly the content that came before it: `system`, `tools`, and every earlier message. That content is the block’s *prefix*, and it’s what the [prefix check](https://platform.claude.com/docs/en/build-with-claude/preserved-thinking/prefix-checks#prefix-check-details) compares.

Like prompt caching, the prefix check depends on an unchanged prefix. The difference is that a change invalidates the thinking after it instead of only causing a cache miss.

Take an app that puts today’s date in its system prompt. At midnight the date changes, and so does the prefix of the thinking already in the conversation. That thinking becomes invalid, and the next request can fail. An append-only app keeps the system prompt as it was, and states the new date in [a message at the end](https://platform.claude.com/docs/en/build-with-claude/preserved-thinking/change-tools-or-instructions#changing-context).
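
A minimal sketch of the append-only version, assuming the app states the date at the top of each new user message. The `add_user_turn` helper, the prompt wording, and the `sig-1` signature are hypothetical.

```python
from datetime import date

# Built once. It holds no date, so it never changes during the conversation.
SYSTEM = "You are a travel assistant. Each user message states the current date."


def add_user_turn(messages, text, today):
    """Hypothetical helper: return the history plus one user message that states the date."""
    turn = {"role": "user", "content": f"Today's date is {today.isoformat()}.\n\n{text}"}
    return messages + [turn]


history = add_user_turn([], "Find a flight to Lisbon.", date(2026, 9, 1))
history.append(
    {
        "role": "assistant",
        "content": [
            {"type": "thinking", "thinking": "", "signature": "sig-1"},  # Hypothetical value.
            {"type": "text", "text": "Here are three options."},
        ],
    }
)
before_midnight = list(history)

# After midnight, only the new message carries the new date. The old date stays where it was.
history = add_user_turn(history, "Book the first one.", date(2026, 9, 2))
```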

<Frame>
  ![An update at the end keeps all thinking valid; a change to turn 2, or to system, invalidates the thinking after it](https://platform.claude.com/docs/images/preserved-thinking-add-or-change.svg)

  | Version of the conversation | Thinking 1 | Thinking 2 | Thinking 3 | Thinking 4 |
  | ----- | ----- | ----- | ----- | ----- |
  | Add an update at the end (message 4 added) | Valid | Valid | Valid | Valid |
  | Change turn 2’s message | Valid | Invalid | Invalid | Valid |
  | Change `system` or `tools` | Invalid | Invalid | Invalid | Valid |
</Frame>

A change invalidates only the thinking that already follows it. The thinking before the change and the thinking Claude produces afterward stay valid.

## If your code changes the system prompt, tools, or history

| If your code… | What to do |
| ----- | ----- |
| Rebuilds the system prompt with the date, a mode, or instruction files | Stop changing `system`. [Append your own instructions as a system message](https://platform.claude.com/docs/en/build-with-claude/preserved-thinking/change-tools-or-instructions#new-instructions), a `role: "system"` entry in `messages`, and [state new values in the newest turn](https://platform.claude.com/docs/en/build-with-claude/preserved-thinking/change-tools-or-instructions#changing-context). For text that other people can edit, see [Text that other people can edit](https://platform.claude.com/docs/en/build-with-claude/preserved-thinking/change-tools-or-instructions#untrusted-text) instead. |
| Adds, removes, or rewords a tool, or gains tools when an MCP server connects | Stop changing `tools`, and [add or remove tools in a system message](https://platform.claude.com/docs/en/build-with-claude/preserved-thinking/change-tools-or-instructions#tool-changes). |
| Trims, collapses, or summarizes older turns, and keeps the latest ones unchanged | [Let the API write the summary, or remove the kept turns’ thinking](https://platform.claude.com/docs/en/build-with-claude/preserved-thinking/change-tools-or-instructions#server-side-trimming). |

Other causes, such as skipping thinking blocks whose text is empty or rebuilding a saved conversation, have fixes of their own: see [Change tools or instructions without failing the prefix check](https://platform.claude.com/docs/en/build-with-claude/preserved-thinking/change-tools-or-instructions). To find yours, [have an agent check your code](https://platform.claude.com/docs/en/build-with-claude/preserved-thinking#hand-to-an-agent).
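
If your code writes its own summary of older turns, the kept turns’ thinking no longer matches its prefix, so it has to go too. The following is a minimal sketch of that fix. It assumes `keep_from` is the index of an assistant message and that every kept assistant message has at least one block besides thinking. Both helper functions are hypothetical.

```python
def without_thinking(message):
    """Hypothetical helper: return the message with its thinking blocks removed."""
    if message["role"] != "assistant" or isinstance(message["content"], str):
        return message
    kept = [block for block in message["content"] if block["type"] != "thinking"]
    return {**message, "content": kept}


def summarize_history(messages, keep_from, summary):
    """Hypothetical helper: replace messages[:keep_from] with a summary message."""
    head = {"role": "user", "content": f"Summary of the earlier conversation: {summary}"}
    # The prefix of every kept block changed, so remove all of the kept thinking.
    return [head] + [without_thinking(message) for message in messages[keep_from:]]


history = [
    {"role": "user", "content": "Plan a three-day trip."},
    {
        "role": "assistant",
        "content": [
            {"type": "thinking", "thinking": "", "signature": "sig-1"},  # Hypothetical value.
            {"type": "text", "text": "Day one: the old town."},
        ],
    },
    {"role": "user", "content": "Add a museum."},
]
trimmed = summarize_history(history, keep_from=1, summary="The user wants a three-day trip.")
```

Store `trimmed` as the conversation’s new history and append to it from then on. Rewriting the summary on a later turn would invalidate the thinking Claude produced after it.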

## What each model does when the prefix check fails

The following models have preserved thinking. They run the prefix check on the Claude API and [some cloud platforms](https://platform.claude.com/docs/en/build-with-claude/preserved-thinking#feature-availability). Unless you [choose a behavior](https://platform.claude.com/docs/en/build-with-claude/preserved-thinking/prefix-checks#preserved-thinking-controls) with `prefix_mismatch_behavior` (Java and PHP: `prefixMismatchBehavior`; C# and Go: `PrefixMismatchBehavior`), the result of a failed check depends on the model you send the request to:

| Model with preserved thinking | Result |
| ----- | ----- |
| Claude Fable 5.2 | 400 error |
| Claude Mythos 5.2 | 400 error |
| Claude Mythos 5.1 | 400 error |
| Claude Opus 5.6 | 400 error |
| Claude Sonnet 5.6 | 400 error |
| Claude Fable 5.1 | [Possible 400 error](https://platform.claude.com/docs/en/build-with-claude/preserved-thinking/prefix-checks#possible-400-error) |
| Claude Opus 5.5 | [Possible 400 error](https://platform.claude.com/docs/en/build-with-claude/preserved-thinking/prefix-checks#possible-400-error) |
| Claude Sonnet 5.5 | [Possible 400 error](https://platform.claude.com/docs/en/build-with-claude/preserved-thinking/prefix-checks#possible-400-error) |
| Claude Haiku 5.5 | [Possible 400 error](https://platform.claude.com/docs/en/build-with-claude/preserved-thinking/prefix-checks#possible-400-error) |

The Message Batches API is an exception. [Batch items](https://platform.claude.com/docs/en/build-with-claude/preserved-thinking/fix-bound-to-a-different-conversation#batches) that leave `prefix_mismatch_behavior` (Java and PHP: `prefixMismatchBehavior`; C# and Go: `PrefixMismatchBehavior`) unset get no error, and the API can drop the failing blocks.
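
The table, the setting, and the batch exception combine in a fixed order: an explicit setting decides first, then the batch rule, then the model. This sketch of that order assumes the Claude API and the model IDs in this page’s metadata. The `failed_check_result` function and its return strings are hypothetical.

```python
ALWAYS_400 = {
    "claude-fable-5-2",
    "claude-mythos-5-2",
    "claude-mythos-5-1",
    "claude-opus-5-6",
    "claude-sonnet-5-6",
}
POSSIBLE_400 = {
    "claude-fable-5-1",
    "claude-opus-5-5",
    "claude-sonnet-5-5",
    "claude-haiku-5-5",
}


def failed_check_result(model, behavior=None, batch=False):
    """Hypothetical helper: describe what a failed prefix check leads to."""
    if model not in ALWAYS_400 | POSSIBLE_400:
        return "not checked"  # Assumes the Claude API, where other models skip the check.
    if behavior == "error":
        return "error"
    if behavior == "drop_block":
        return "blocks dropped"
    if batch:
        return "no error, blocks can be dropped"  # Batch item with the setting unset.
    return "error" if model in ALWAYS_400 else "error or no error"
```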

<Tip>
  Code that follows [the three habits of an append-only integration](https://platform.claude.com/docs/en/build-with-claude/preserved-thinking/prefix-checks#prefix-check) doesn’t cause prefix check failures.
</Tip>

### Models with a possible 400 error

On a model marked “Possible 400 error,” there are two cases for a request that fails the prefix check:

* **A 400 error:** The API rejects the request.
* **No error:** The failing blocks reach the model like any other input, and you’re billed for them. Claude works from reasoning about content that has since changed.

You can [check which case a request gets](https://platform.claude.com/docs/en/build-with-claude/preserved-thinking/prefix-checks#check-which-case), but write your code to [handle both cases](https://platform.claude.com/docs/en/build-with-claude/preserved-thinking/prefix-checks#handle-either-outcome).

On two platforms, the 400 error on these models depends on when your account or project first used any Claude model there:

* **Amazon Bedrock:** The error applies to AWS accounts that first used Claude on Bedrock on or after August 31, 2026.
* **Claude Models on Google Cloud (Google managed):** The error applies to Google Cloud projects that first used Claude there on or after August 31, 2026.

Accounts and projects that first used Claude on those platforms before that date can get either case.
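
The date rule can be sketched as a single comparison, in which the cutoff day itself gets the error. The platform labels and the `expected_case` function are hypothetical, and the sketch assumes a model marked “Possible 400 error” with the setting unset.

```python
from datetime import date

CUTOFF = date(2026, 8, 31)
DATED_PLATFORMS = {"bedrock", "google-managed"}  # Hypothetical labels for the two platforms.


def expected_case(platform, first_used):
    """Hypothetical helper: first_used is when the account or project first used Claude there."""
    if platform in DATED_PLATFORMS and first_used >= CUTOFF:
        return "400 error"
    return "either case"  # Older accounts and projects, and all other platforms.
```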

## Handle both cases

To get the same result on every request, make your integration append-only or set `prefix_mismatch_behavior`. Otherwise, your code must handle both cases.

* **Append-only:** with [the three habits](https://platform.claude.com/docs/en/build-with-claude/preserved-thinking/prefix-checks#prefix-check), your code doesn’t cause prefix check failures.
* **The setting:** with `"error"` on every request, each failure is a 400 error, and you [catch it in code](https://platform.claude.com/docs/en/build-with-claude/preserved-thinking/fix-bound-to-a-different-conversation#handle-the-error-in-code).
* **Both cases:** if you leave the setting unset, catch the 400 error, and [watch for failing thinking that reached Claude](https://platform.claude.com/docs/en/build-with-claude/preserved-thinking/prefix-checks#watch-production-traffic).

To recover after a 400 error, send `"drop_block"` on that conversation’s later requests. Dropping blocks has a cost: see [What dropping thinking costs](https://platform.claude.com/docs/en/build-with-claude/preserved-thinking/fix-bound-to-a-different-conversation#drop-block-cost). Don’t send it on all your conversations to hide errors.
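
A minimal sketch of per-conversation recovery, assuming a `send` function that posts the request with the `thinking-binding-controls-2026-08-01` beta header and raises an exception on a 400 response. `BadRequest` stands in for your SDK’s 400 error type. It and the other names here are hypothetical.

```python
import logging

logger = logging.getLogger(__name__)


class BadRequest(Exception):
    """Hypothetical stand-in for your SDK's 400 error type."""


def with_drop_block(request):
    """Return a copy of the request with prefix_mismatch_behavior set to drop_block."""
    binding = {"prefix_mismatch_behavior": "drop_block"}
    return {**request, "thinking": {**request["thinking"], "block_binding": binding}}


def send_with_recovery(send, request, conversation_id, recovering):
    """Hypothetical helper: use drop_block only on conversations that already failed."""
    if conversation_id in recovering:
        return send(with_drop_block(request))
    try:
        return send(request)
    except BadRequest as error:
        if "bound to a different conversation" not in str(error):
            raise  # A different 400 error, which drop_block wouldn't fix.
        recovering.add(conversation_id)
        logger.warning("Prefix check failed in conversation %s", conversation_id)
        return send(with_drop_block(request))


sent = []


def fake_send(request):
    """Simulates a conversation that fails unless the request sets block_binding."""
    sent.append(request)
    if "block_binding" not in request["thinking"]:
        raise BadRequest("thinking block is bound to a different conversation")
    return "ok"


recovering = set()
request = {"thinking": {"type": "adaptive"}, "messages": []}
first = send_with_recovery(fake_send, request, "conv-1", recovering)   # Fails, then retries.
second = send_with_recovery(fake_send, request, "conv-1", recovering)  # Drops from the start.
```

The warning keeps the failure visible, so you can still find and fix the change that caused it.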

## Technical details

### How the prefix check works

The models with preserved thinking record a fingerprint of each thinking block’s prefix in its `signature`. The API reference calls the prefix check the conversation check, and the 400 error says that a failing block `is bound to a different conversation`.
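
A toy model shows why a per-block fingerprint invalidates only the thinking after a change. This sketch uses SHA-256 over sorted JSON and plain strings as messages. Both are assumptions for illustration, not the real `signature` format, and the function names are hypothetical.

```python
import hashlib
import json


def fingerprint(system, tools, messages):
    """Toy fingerprint (assumption): SHA-256 of the prefix as JSON with sorted keys."""
    canonical = json.dumps([system, tools, messages], sort_keys=True)
    return hashlib.sha256(canonical.encode("utf-8")).hexdigest()


def check_blocks(system, tools, messages, records):
    """Compare each block's recorded fingerprint with its prefix in this request."""
    return [fingerprint(system, tools, messages[:count]) == saved for count, saved in records]


system, tools = "Be brief.", []
messages = ["message 1", "message 2", "message 3"]

# One record per thinking block: how many messages preceded it, and their fingerprint.
records = [(count, fingerprint(system, tools, messages[:count])) for count in (1, 2, 3)]

appended = check_blocks(system, tools, messages + ["message 4"], records)
edited = check_blocks(system, tools, ["message 1", "changed", "message 3"], records)
new_system = check_blocks("Be thorough.", tools, messages, records)

print(appended)    # [True, True, True]
print(edited)      # [True, False, False]
print(new_system)  # [False, False, False]
```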

### Which models run the prefix check

The prefix check runs on the Claude API and on [some cloud platforms](https://platform.claude.com/docs/en/build-with-claude/preserved-thinking#feature-availability). It checks thinking blocks that a [model with preserved thinking](https://platform.claude.com/docs/en/build-with-claude/preserved-thinking/prefix-checks#outcomes) produced, on requests to one of those models. On the Claude API, other models, such as Claude Opus 5, don’t run it, and it doesn’t cover their blocks.

### What counts as a change

* **Each block is checked against its own record.** The API compares what’s before a block in this request with what its signature recorded when Claude produced it. Your last request plays no part. The prefix check looks only at content, not at sessions, IDs, or users. The same content in a new request or a fork passes it.
* **The prefix check compares what you sent, not what Claude read.** [Compaction at a token threshold](https://platform.claude.com/docs/en/build-with-claude/compaction-threshold) and context editing change only what Claude reads, so they never count. After a threshold compaction block, the API compares only the messages from that block on, plus `system` and `tools`. With [async tools](https://platform.claude.com/docs/en/agents-and-tools/tool-use/async-tools-with-other-features#preserved-thinking), it also compares each tool call that was still running at that block and the call’s last result before it. On-demand compaction has its own conditions: see [Conditions for kept thinking to stay valid](https://platform.claude.com/docs/en/build-with-claude/compaction-thinking-blocks#conditions-for-kept-thinking-to-stay-valid). For a file sent by URL and, on the Claude API, [an MCP tool list](https://platform.claude.com/docs/en/agents-and-tools/mcp-connector#pin-mcp-tool-list), the API compares what it fetched instead.
* **The thinking you send must be an unbroken run.** Thinking blocks aren’t compared as content. But each one you send, apart from the first, must have the same previous thinking block as when Claude produced it. So you can [leave out the oldest, the newest, or all of them](https://platform.claude.com/docs/en/build-with-claude/preserved-thinking/change-tools-or-instructions#leave-out-thinking), but not one in between.

A change can be as small as one word of a tool description. Changing, inserting, moving, or deleting an earlier message counts, whatever its role. So does changing text before a thinking block in its own message.
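
The unbroken-run rule is simple to test locally before you send a request. This is a minimal sketch, assuming your code records which thinking block came before each new one when Claude produced it. The `is_unbroken_run` function and the block names `t1` to `t4` are hypothetical.

```python
def is_unbroken_run(previous, sent):
    """Hypothetical check: each sent block after the first keeps its original predecessor."""
    return all(previous.get(current) == before for before, current in zip(sent, sent[1:]))


# Assumption: your code stored each block's predecessor when Claude produced the block.
previous = {"t1": None, "t2": "t1", "t3": "t2", "t4": "t3"}

print(is_unbroken_run(previous, ["t3", "t4"]))        # True: oldest left out
print(is_unbroken_run(previous, ["t1", "t2"]))        # True: newest left out
print(is_unbroken_run(previous, []))                  # True: all left out
print(is_unbroken_run(previous, ["t1", "t3", "t4"]))  # False: one in between left out
print(is_unbroken_run(previous, ["t2", "t1"]))        # False: moved
```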

### What doesn’t count

| This doesn’t count | Because |
| ----- | ----- |
| `model`, `effort`, `max_tokens`, `tool_choice`, `metadata`, `thinking.display`, and other parameters | Only `system`, `tools`, and messages are compared |
| JSON formatting or key order | The API compares parsed JSON, not its text |
| `cache_control` markers | They say where to cache, and aren’t content that Claude reads |
| A tool with `defer_loading: true` that nothing has referred to | It isn’t in Claude’s context until something refers to it |
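
When you compare two logged request bodies to find a change, filtering out these differences removes most of the noise. The following sketch is a local debugging aid with hypothetical function names, not the API’s comparison. It assumes `cache_control` appears only at the top level of a block or tool, and it doesn’t model `defer_loading`, so it can report a deferred tool that the API would ignore.

```python
def strip_cache(item):
    # Assumption: cache_control sits at the top level of each block or tool.
    return {key: value for key, value in item.items() if key != "cache_control"}


def comparable_content(content):
    if isinstance(content, str):
        return content
    # Thinking blocks aren't compared as content, so leave them out.
    return [strip_cache(block) for block in content if block.get("type") != "thinking"]


def comparable(request):
    """Keep only system, tools, and messages. Other parameters don't count."""
    return {
        "system": comparable_content(request.get("system", "")),
        "tools": [strip_cache(tool) for tool in request.get("tools", [])],
        "messages": [
            {"role": message["role"], "content": comparable_content(message["content"])}
            for message in request["messages"]
        ],
    }


def first_change(earlier, later):
    """Hypothetical helper: name the first part of the earlier request that changed."""
    old, new = comparable(earlier), comparable(later)
    for field in ("system", "tools"):
        if old[field] != new[field]:  # Dictionary equality ignores key order.
            return field
    for index, message in enumerate(old["messages"]):
        if index >= len(new["messages"]) or new["messages"][index] != message:
            return f"messages.{index}"
    return None  # The later request only appended messages.


earlier = {
    "max_tokens": 1000,
    "system": [{"type": "text", "text": "Be brief."}],
    "messages": [{"role": "user", "content": "Hi"}],
}
later = {
    "max_tokens": 16000,
    "system": [{"text": "Be brief.", "type": "text", "cache_control": {"type": "ephemeral"}}],
    "messages": [{"role": "user", "content": "Hi"}, {"role": "assistant", "content": "Hello"}],
}
print(first_change(earlier, later))  # None
```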

### Set `prefix_mismatch_behavior`

The [beta header](https://platform.claude.com/docs/en/api/beta-headers#beta-features-on-other-platforms) `thinking-binding-controls-2026-08-01` adds the setting `thinking.block_binding.prefix_mismatch_behavior` and the response’s `input_transformations` array.

| Value | If a block fails the prefix check |
| ----- | ----- |
| `"error"` | The API rejects the request with a 400 error that names the first invalid block |
| `"drop_block"` | The API drops the invalid blocks, and the request succeeds. You aren’t billed for those blocks, but [dropping them can cost more](https://platform.claude.com/docs/en/build-with-claude/preserved-thinking/fix-bound-to-a-different-conversation#drop-block-cost) |
| Not set or `null` | [Depends on the model](https://platform.claude.com/docs/en/build-with-claude/preserved-thinking/prefix-checks#outcomes) |

While the change is in place, blocks that fail the prefix check stay invalid on every later request that sends them. The setting applies only to the request that carries it. With thinking off (`"disabled"` or `"between_tools"`), sending the setting returns a 400 error on every model.
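
If your code turns thinking on and off, it can build the `thinking` object in one place and omit the setting when thinking is off. This is a minimal sketch, assuming `"disabled"` and `"between_tools"` are values of `thinking.type`. The `thinking_config` function is hypothetical.

```python
# Assumption: these are the thinking.type values that turn thinking off.
THINKING_OFF = {"disabled", "between_tools"}


def thinking_config(thinking_type, behavior=None):
    """Hypothetical helper: build the thinking object for one request."""
    if behavior not in (None, "error", "drop_block"):
        raise ValueError(f"Unknown prefix_mismatch_behavior: {behavior!r}")
    config = {"type": thinking_type}
    # Sending the setting with thinking off returns a 400 error, so leave it out.
    if behavior is not None and thinking_type not in THINKING_OFF:
        config["block_binding"] = {"prefix_mismatch_behavior": behavior}
    return config
```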

The following request sets `prefix_mismatch_behavior` to `"drop_block"`. On a first turn there’s no thinking to send back, so `input_transformations` comes back empty:

<CodeGroup>
  ```bash cURL
  curl https://api.anthropic.com/v1/messages \
    -H "x-api-key: $ANTHROPIC_API_KEY" \
    -H "anthropic-version: 2026-10-21" \
    -H "anthropic-beta: thinking-binding-controls-2026-08-01" \
    -H "content-type: application/json" \
    -d '{
      "model": "claude-opus-5-6",
      "max_tokens": 16000,
      "thinking": {
        "type": "adaptive",
        "block_binding": {
          "prefix_mismatch_behavior": "drop_block"
        }
      },
      "messages": [
        {
          "role": "user",
          "content": "What is the greatest common divisor of 1071 and 462?"
        }
      ]
    }'
  ```

  ```bash CLI
  ant beta:messages create --beta thinking-binding-controls-2026-08-01 <<'YAML'
  model: claude-opus-5-6
  max_tokens: 16000
  thinking:
    type: adaptive
    block_binding:
      prefix_mismatch_behavior: drop_block
  messages:
    - role: user
      content: What is the greatest common divisor of 1071 and 462?
  YAML
  ```

  ```python Python
  import anthropic

  client = anthropic.Anthropic()

  response = client.beta.messages.create(
      model="claude-opus-5-6",
      max_tokens=16000,
      thinking={
          "type": "adaptive",
          "block_binding": {"prefix_mismatch_behavior": "drop_block"},
      },
      messages=[
          {
              "role": "user",
              "content": "What is the greatest common divisor of 1071 and 462?",
          }
      ],
      betas=["thinking-binding-controls-2026-08-01"],
  )

  for block in response.content:
      if block.type == "text":
          print(block.text)

  print(f"Input transformations: {len(response.input_transformations or [])}")
  ```

  ```typescript TypeScript
  import Anthropic from "@anthropic-ai/sdk";

  const client = new Anthropic();

  const response = await client.beta.messages.create({
    model: "claude-opus-5-6",
    max_tokens: 16000,
    thinking: {
      type: "adaptive",
      block_binding: { prefix_mismatch_behavior: "drop_block" }
    },
    messages: [
      { role: "user", content: "What is the greatest common divisor of 1071 and 462?" }
    ],
    betas: ["thinking-binding-controls-2026-08-01"]
  });

  for (const block of response.content) {
    if (block.type === "text") {
      console.log(block.text);
    }
  }
  console.log(`Input transformations: ${response.input_transformations?.length ?? 0}`);
  ```

  ```csharp C#
  using Anthropic;
  using Anthropic.Models.Beta;
  using Anthropic.Models.Beta.Messages;
  using Model = Anthropic.Models.Messages.Model;

  AnthropicClient client = new();

  var response = await client.Beta.Messages.Create(
      new()
      {
          Model = Model.ClaudeOpus5_6,
          MaxTokens = 16000,
          Thinking = new BetaThinkingConfigAdaptive
          {
              BlockBinding = new()
              {
                  PrefixMismatchBehavior = BetaThinkingPrefixMismatchBehavior.DropBlock,
              },
          },
          Messages =
          [
              new BetaUserMessageParam
              {
                  Content = "What is the greatest common divisor of 1071 and 462?",
              },
          ],
          Betas = [AnthropicBeta.ThinkingBindingControls2026_08_01],
      }
  );

  foreach (var block in response.Content)
  {
      if (block.TryPickText(out var textBlock))
      {
          Console.WriteLine(textBlock.Text);
      }
  }

  Console.WriteLine($"Input transformations: {response.InputTransformations?.Count ?? 0}");
  ```

  ```go Go
  package main

  import (
  	"context"
  	"fmt"
  	"log"

  	"github.com/anthropics/anthropic-sdk-go/v2"
  )

  func main() {
  	client := anthropic.NewClient()

  	response, err := client.Beta.Messages.New(context.TODO(), anthropic.BetaMessageNewParams{
  		Model:     anthropic.ModelClaudeOpus5_6,
  		MaxTokens: 16000,
  		Thinking: anthropic.BetaThinkingConfigParamUnion{
  			OfAdaptive: &anthropic.BetaThinkingConfigAdaptiveParam{
  				BlockBinding: anthropic.BetaThinkingBlockBindingParam{
  					PrefixMismatchBehavior: anthropic.BetaThinkingPrefixMismatchBehaviorDropBlock,
  				},
  			},
  		},
  		Messages: []anthropic.BetaMessageParam{
  			anthropic.NewBetaUserMessage(anthropic.NewBetaTextBlock("What is the greatest common divisor of 1071 and 462?")),
  		},
  		Betas: []anthropic.AnthropicBeta{anthropic.AnthropicBetaThinkingBindingControls2026_08_01},
  	})
  	if err != nil {
  		log.Fatal(err)
  	}

  	for _, block := range response.Content {
  		if textBlock, ok := block.AsAny().(anthropic.BetaTextBlock); ok {
  			fmt.Println(textBlock.Text)
  		}
  	}
  	fmt.Printf("Input transformations: %d\n", len(response.InputTransformations))
  }
  ```

  ```java Java
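  import com.anthropic.client.AnthropicClient;
  import com.anthropic.client.okhttp.AnthropicOkHttpClient;
  import com.anthropic.models.beta.AnthropicBeta;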
  import com.anthropic.models.beta.messages.BetaMessage;
  import com.anthropic.models.beta.messages.BetaThinkingBlockBinding;
  import com.anthropic.models.beta.messages.BetaThinkingConfigAdaptive;
  import com.anthropic.models.beta.messages.BetaThinkingPrefixMismatchBehavior;
  import com.anthropic.models.beta.messages.MessageCreateParams;
  import com.anthropic.models.messages.Model;

  void main() {
      AnthropicClient client = AnthropicOkHttpClient.fromEnv();

      MessageCreateParams params = MessageCreateParams.builder()
          .model(Model.CLAUDE_OPUS_5_6)
          .maxTokens(16000L)
          .addBeta(AnthropicBeta.THINKING_BINDING_CONTROLS_2026_08_01)
          .thinking(BetaThinkingConfigAdaptive.builder()
              .blockBinding(BetaThinkingBlockBinding.builder()
                  .prefixMismatchBehavior(BetaThinkingPrefixMismatchBehavior.DROP_BLOCK)
                  .build())
              .build())
          .addUserMessage("What is the greatest common divisor of 1071 and 462?")
          .build();

      BetaMessage response = client.beta().messages().create(params);

      response.content().stream()
          .flatMap(block -> block.text().stream())
          .forEach(textBlock -> IO.println(textBlock.text()));
      IO.println("Input transformations: "
          + response.inputTransformations().map(List::size).orElse(0));
  }
  ```

  ```php PHP
  <?php

  require_once __DIR__ . '/vendor/autoload.php';

  use Anthropic\Beta\AnthropicBeta;
  use Anthropic\Beta\Messages\BetaTextBlock;
  use Anthropic\Beta\Messages\BetaThinkingBlockBinding;
  use Anthropic\Beta\Messages\BetaThinkingConfigAdaptive;
  use Anthropic\Beta\Messages\BetaThinkingPrefixMismatchBehavior;
  use Anthropic\Client;
  use Anthropic\Messages\Model;

  $client = new Client();

  $response = $client->beta->messages->create(
      model: Model::CLAUDE_OPUS_5_6,
      maxTokens: 16000,
      thinking: BetaThinkingConfigAdaptive::with(
          blockBinding: BetaThinkingBlockBinding::with(
              prefixMismatchBehavior: BetaThinkingPrefixMismatchBehavior::DROP_BLOCK,
          ),
      ),
      messages: [
          ['role' => 'user', 'content' => 'What is the greatest common divisor of 1071 and 462?'],
      ],
      betas: [AnthropicBeta::THINKING_BINDING_CONTROLS_2026_08_01],
  );

  foreach ($response->content as $block) {
      if ($block instanceof BetaTextBlock) {
          echo $block->text, PHP_EOL;
      }
  }

  echo 'Input transformations: ', count($response->inputTransformations ?? []), PHP_EOL;
  ```

  ```ruby Ruby
  require "anthropic"

  client = Anthropic::Client.new

  response = client.beta.messages.create(
    model: Anthropic::Model::CLAUDE_OPUS_5_6,
    max_tokens: 16_000,
    thinking: {
      type: "adaptive",
      block_binding: { prefix_mismatch_behavior: "drop_block" }
    },
    messages: [
      { role: "user", content: "What is the greatest common divisor of 1071 and 462?" }
    ],
    betas: [Anthropic::AnthropicBeta::THINKING_BINDING_CONTROLS_2026_08_01]
  )

  response.content.each do |block|
    puts block.text if block.is_a?(Anthropic::Beta::BetaTextBlock)
  end

  puts "Input transformations: #{response.input_transformations&.length || 0}"
  ```

  ```rust Rust
  use anthropic::{
      Client,
      types::{
          beta::{
              AnthropicBeta,
              messages::{
                  BetaMessageParam, BetaThinkingBlockBinding, BetaThinkingConfigAdaptive,
                  BetaThinkingPrefixMismatchBehavior, MessageCreateParams,
              },
          },
          messages::Model,
      },
  };

  #[tokio::main]
  async fn main() -> anthropic::Result<()> {
      let client = Client::from_env()?;

      let binding = BetaThinkingBlockBinding::new()
          .prefix_mismatch_behavior(BetaThinkingPrefixMismatchBehavior::DropBlock);
      let question = BetaMessageParam::user("What is the greatest common divisor of 1071 and 462?");
      let params = MessageCreateParams::builder()
          .model(Model::ClaudeOpus5_6)
          .max_tokens(16_000)
          .messages([question])
          .thinking(BetaThinkingConfigAdaptive::new().block_binding(binding))
          .add_beta(AnthropicBeta::ThinkingBindingControls2026_08_01)
          .build();
      let response = client.beta().messages().create(params).await?;
      println!("{}", response.text());

      let transformations = response.input_transformations.unwrap_or_default();
      println!("Input transformations: {}", transformations.len());
      Ok(())
  }
  ```
</CodeGroup>

### Watch production traffic

With `prefix_mismatch_behavior` unset, a request that fails the prefix check might get no error on [some models](https://platform.claude.com/docs/en/build-with-claude/preserved-thinking/prefix-checks#outcomes). The thinking blocks that failed it then reach the model. To find those blocks in production traffic, send the `thinking-binding-controls-2026-08-01` beta header, leave the setting unset, and log each response’s `input_transformations` array. The header adds that array and doesn’t change what the model receives.

Each of those blocks gets its own `thinking_mismatch_allowed` entry in that array. One entry looks like this:

```json
{
  "input_transformations": [
    {
      "type": "thinking_mismatch_allowed",
      "path": "messages.1.content.0",
      "reason": "prefix_binding_mismatch"
    }
  ]
}
```
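
To log which block each entry names, you can follow its `path` through the request you sent. This is a minimal sketch, assuming the request and response are parsed JSON and that `path` indexes the request as sent. The `mismatched_blocks` function and the `sig-1` signature are hypothetical.

```python
def mismatched_blocks(request, response):
    """Hypothetical helper: pair each thinking_mismatch_allowed path with its block."""
    found = []
    for entry in response.get("input_transformations") or []:
        if entry["type"] != "thinking_mismatch_allowed":
            continue
        node = request
        # Assumption: the path is dot-separated keys and list indexes into the request.
        for part in entry["path"].split("."):
            node = node[int(part)] if isinstance(node, list) else node[part]
        found.append((entry["path"], node))
    return found


request = {
    "messages": [
        {"role": "user", "content": "Hi"},
        {
            "role": "assistant",
            "content": [{"type": "thinking", "thinking": "", "signature": "sig-1"}],
        },
    ]
}
response = {
    "input_transformations": [
        {
            "type": "thinking_mismatch_allowed",
            "path": "messages.1.content.0",
            "reason": "prefix_binding_mismatch",
        }
    ]
}
for path, block in mismatched_blocks(request, response):
    print(path, block["type"])  # messages.1.content.0 thinking
```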

To find the change, see [Find what your code changed](https://platform.claude.com/docs/en/build-with-claude/preserved-thinking/fix-bound-to-a-different-conversation#find-the-change).

### Check which case you get

On [some models](https://platform.claude.com/docs/en/build-with-claude/preserved-thinking/prefix-checks#outcomes), a request that fails the prefix check might get the 400 error or no error. This test shows which one a request gets:

1. Take a conversation that holds a thinking block from one of those models. Change or add the system prompt (`system`). The block then fails the prefix check, because the system prompt changed after Claude produced the block.
2. Send it to the same model with the `thinking-binding-controls-2026-08-01` beta header, and leave `prefix_mismatch_behavior` unset.

The response is one of these:

* **A [400 error](https://platform.claude.com/docs/en/build-with-claude/preserved-thinking/fix-bound-to-a-different-conversation#prefix-mismatch-error) that says `bound to a different conversation`:** The API rejected the request because a block failed the prefix check.
* **A 200 response whose `input_transformations` array has `thinking_mismatch_allowed` entries:** The request got no error. Each entry names a thinking block that failed the prefix check and reached Claude.
* **A 200 response whose `input_transformations` array is empty:** No block failed the prefix check, so the test shows nothing. Check that the conversation holds a thinking block from that model.

The result describes that one request and promises nothing about later ones, so write your code to [handle both cases](https://platform.claude.com/docs/en/build-with-claude/preserved-thinking/prefix-checks#handle-either-outcome).
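
The test can be sketched as two functions: one builds the request, and one reads the response. This assumes `system` is a string and that you send the request yourself with the beta header. The names `build_probe` and `classify`, and the text added to `system`, are hypothetical.

```python
import json


def build_probe(request):
    """Hypothetical helper: change system and leave prefix_mismatch_behavior unset."""
    thinking = {k: v for k, v in request["thinking"].items() if k != "block_binding"}
    # Assumption: system is a string or absent.
    system = (request.get("system", "") + " Prefix check test.").strip()
    return {**request, "system": system, "thinking": thinking}


def classify(status, body):
    """Hypothetical helper: map the HTTP status and parsed body to one of the cases."""
    if status == 400 and "bound to a different conversation" in json.dumps(body):
        return "400 error"
    if status == 200:
        entries = body.get("input_transformations") or []
        if any(entry["type"] == "thinking_mismatch_allowed" for entry in entries):
            return "no error"
        if not entries:
            return "inconclusive"  # Check that the conversation holds a thinking block.
    return "unexpected response"
```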

## Next steps

<CardGroup cols={2}>
  <Card title="Change tools or instructions without failing the prefix check" icon="edit" href="https://platform.claude.com/docs/en/build-with-claude/preserved-thinking/change-tools-or-instructions">
    What to send instead of each change your code makes to a conversation.
  </Card>

  <Card title="Fix a thinking block bound to a different conversation" icon="wrench" href="https://platform.claude.com/docs/en/build-with-claude/preserved-thinking/fix-bound-to-a-different-conversation">
    Recover a failing conversation, find what your code changes, and test that the change is gone.
  </Card>

  <Card title="Preserved thinking" icon="book" href="https://platform.claude.com/docs/en/build-with-claude/preserved-thinking">
    What preserved thinking is, what a thinking block is tied to, and switching models or accounts.
  </Card>
</CardGroup>